# Admin API keys
Source: https://claude.com/docs/government/org-admin/admin-api-keys

Admin API keys let organization owners give a script read-only access to their organization's audit events, usage reports, or both.

> **Who this is for:** Owners and Primary Owners who create keys for the security, finance, or reporting tools that read their organization's data.

An admin API key lets a script read your organization's Claude for Government audit events, usage reports, or both, without anyone signing in. Keys are read-only, and a key created in the organization admin portal reads only that organization's data.

> [!NOTE]
>
> These cases are covered on other pages:
>
> * **A key that reads audit events for every organization in your tenant**: see [Managing API keys](/docs/government/org-admin/compliance-api#managing-api-keys) for the Compliance API
> * **A key that reads usage and estimated cost across organizations in your tenant**: see [Tenant usage keys](/docs/government/tenant-admin/usage-keys)

## What a key can read

You choose what a key can read when you create it, and you can't change the choice afterward.

In the organization admin portal, Owners, Primary Owners, and tenant administrators can select a choice only when the setting it depends on is on.

| **This key can read** | Setting that must be on |
| - | - |
| **Compliance activity feed**, for the [Compliance API](/docs/government/org-admin/compliance-api) | [**Compliance API**](/docs/government/config/settings#compliance-api) |
| **Usage and cost reports**, for the [Analytics API](/docs/government/org-admin/analytics-api) | [**Analytics API**](/docs/government/config/settings#analytics-api) |

A key created in the organization admin portal with **Usage and cost reports** can read each member's usage and estimated cost, by the hour, with the member's name and email address. Neither API returns conversation content, files, or anything your users type into Claude.

A key created for only one of the two APIs gets a 403 error from the other.
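
Because you can't change the choice later, it helps to work out what a tool needs before you create its key. This minimal sketch restates the table and the 403 rule as code. The names `REQUIRED_CHOICE`, `choices_needed`, and `gets_403` are hypothetical and aren't part of either API.

```python
# Hypothetical names for illustration; they aren't part of either API.
# Maps each API to the choice it needs under "This key can read".
REQUIRED_CHOICE = {
    "Compliance API": "Compliance activity feed",
    "Analytics API": "Usage and cost reports",
}


def choices_needed(apis: list[str]) -> set[str]:
    """Return the choices to select for a tool that calls these APIs."""
    return {REQUIRED_CHOICE[api] for api in apis}


def gets_403(key_choices: set[str], api: str) -> bool:
    """Return True if a key lacks the choice that this API needs."""
    return REQUIRED_CHOICE[api] not in key_choices


# A finance tool that calls only the Analytics API.
finance_key = choices_needed(["Analytics API"])
print(gets_403(finance_key, "Analytics API"))   # False
print(gets_403(finance_key, "Compliance API"))  # True
```

Selecting only what a tool calls limits what a leaked key exposes. If the tool later needs the other API, create a new key for it.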

## Create a key

Each organization can hold up to 50 active keys, regardless of what each key can read. Revoked keys don't count toward the limit.

1. In the [organization admin portal](/docs/government/org-admin/overview#who-can-access-it), go to **Settings > Admin API keys**.
2. Under **This key can read**, make sure that **Compliance activity feed**, **Usage and cost reports**, or both are selected.
3. Enter a name and click **Create key**.
4. Copy the key and store it somewhere safe, then click **Done**.

> [!WARNING]
>
> The full key is shown **only once**. If you lose it, create a new key and revoke the old one.
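
One way to keep the key out of source code is to have the script read it from an environment variable and log only its last characters. This is a minimal sketch: the variable name `ADMIN_API_KEY`, both helper functions, and the choice of four visible characters are assumptions, so adapt them to your secret store.

```python
import os
from collections.abc import Mapping

# Assumption: hypothetical variable name; use whatever your secret store sets.
KEY_VARIABLE = "ADMIN_API_KEY"


def load_admin_key(env: Mapping[str, str] = os.environ) -> str:
    """Read the key from the environment, and fail early if it's missing."""
    key = env.get(KEY_VARIABLE, "").strip()
    if not key:
        raise RuntimeError(f"Set {KEY_VARIABLE} before running this script.")
    return key


def key_hint(key: str, visible: int = 4) -> str:
    """Return a log-safe hint that shows only the key's last characters."""
    # Assumption: four characters; the portal may show a different number.
    if visible <= 0 or len(key) <= visible:
        return "..."  # Never reveal the whole value.
    return "..." + key[-visible:]


# A placeholder value, not a real key format.
example_key = load_admin_key({KEY_VARIABLE: "placeholder-value-ab12"})
print(key_hint(example_key))  # ...ab12
```

Logging the last characters lets you match a tool to its row in the portal's **Key** column without writing the full key to a log.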

## Rotate or revoke a key

Keys never expire, and they aren't tied to the person who created them. When someone who has a key changes roles or leaves, the key keeps working until you revoke it.

* **Rotate a key without interrupting the tool that uses it**: [create a new key](#create-a-key) with the same choices under **This key can read**, switch the tool to it, confirm that data still arrives, and then revoke the old key.
* **Revoke a key**: go to **Settings > Admin API keys** in the [organization admin portal](/docs/government/org-admin/overview#who-can-access-it), find the key by the last characters in its **Key** column, click **Revoke** in its row, and click **Revoke** in the dialog. Owners, Primary Owners, and tenant administrators can revoke any of the organization's keys. Revoking takes effect immediately and can't be undone, and the next request made with the key returns a 401 error.
* **Rotate or revoke a key created in the tenant admin portal**: a tenant administrator goes to **Settings > Admin API keys** in the [tenant admin portal](/docs/government/tenant-admin/overview), or to **Settings > Compliance API keys** if the portal shows that instead, and follows the same steps there.
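
You create and revoke keys in the portal, but you can script the two rotation steps in between: switching the tool and confirming that data still arrives. In this sketch, `switch_key`, `set_tool_key`, and `data_arrives` are hypothetical names that stand in for your own tooling, and the rollback to the old key is an added assumption rather than a required step.

```python
from collections.abc import Callable


def switch_key(
    old_key: str,
    new_key: str,
    set_tool_key: Callable[[str], None],  # Hypothetical: updates the tool's secret.
    data_arrives: Callable[[], bool],     # Hypothetical: checks for fresh data.
) -> bool:
    """Switch the tool to new_key; return True if it's safe to revoke old_key."""
    set_tool_key(new_key)
    confirmed = False
    try:
        confirmed = data_arrives()
    finally:
        # Assumption: roll back on a failed check or an exception.
        # This works only because the old key hasn't been revoked yet.
        if not confirmed:
            set_tool_key(old_key)
    return confirmed


# Simulate a tool whose check passes once it holds the new key.
tool = {"key": "old"}
safe_to_revoke = switch_key(
    old_key="old",
    new_key="new",
    set_tool_key=lambda key: tool.update(key=key),
    data_arrives=lambda: tool["key"] == "new",
)
print(safe_to_revoke, tool["key"])  # True new
```

Revoking comes last because it can't be undone. Both keys are active during the switch, so an organization that already has 50 active keys needs to revoke an unused one first.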

Anthropic can also revoke a key created in either portal, such as one that has leaked. [Deactivating an organization](/docs/government/tenant-admin/organizations#deactivating-an-organization) revokes all of its keys, so if Anthropic reactivates the organization, create new keys.
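
A key can be revoked without the tool's owner knowing, so a script should report key errors instead of retrying them. This sketch covers only the two status codes on this page. The function name and messages are hypothetical. Either code may have other causes.

```python
from typing import Optional


def explain_key_error(status: int) -> Optional[str]:
    """Hypothetical helper: suggest a likely cause for a key-related status."""
    if status == 401:
        # After a key is revoked in the portal, the next request returns a 401.
        return "The key may be revoked. Create a new key; retrying won't help."
    if status == 403:
        # The key's choices are fixed, so a missing choice needs a new key.
        return "The key may not read this API. Create a key with the right choice."
    return None  # Not a status that this page ties to the key.


print(explain_key_error(200))  # None
```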

Turning off the [**Compliance API**](/docs/government/config/settings#compliance-api), [**Analytics API**](/docs/government/config/settings#analytics-api), or [**Tenant usage keys**](/docs/government/config/settings#tenant-usage-keys) setting doesn't revoke keys. A key that you don't revoke works again once the setting is back on.
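
The difference between turning off a setting and revoking a key can be modeled as two independent conditions. This minimal sketch uses a hypothetical `KeyState` class for one key and one API, and it assumes that the key can't read data while the setting is off.

```python
from dataclasses import dataclass


@dataclass
class KeyState:
    """Hypothetical model of one key and the setting its API depends on."""

    revoked: bool = False    # Permanent once True.
    setting_on: bool = True  # Can be turned off and back on.

    def works(self) -> bool:
        # Assumption: the key can't read data while the setting is off.
        return self.setting_on and not self.revoked


kept, revoked = KeyState(), KeyState()

# Turn the setting off, and revoke only one of the keys.
kept.setting_on = revoked.setting_on = False
revoked.revoked = True
print(kept.works(), revoked.works())  # False False

# Turn the setting back on: only the key that wasn't revoked works again.
kept.setting_on = revoked.setting_on = True
print(kept.works(), revoked.works())  # True False
```

To stop a key for good, revoke it rather than relying on the setting.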