# Analytics
Source: https://claude.com/docs/government/org-admin/analytics

Review your organization's requests, tokens, spend, active users, top users, and credit balance over time, and download the data as CSV files for reporting.

> **Who this is for:** Organization owners who need to understand how their organization is using Claude and how quickly it is consuming credits.

The **Analytics** page shows requests, tokens, spend, active users, top users, and credit balance over time across your organization. Usage figures on this page come from the same metering that enforces your users' spend limits. On the **Overview** tab, times are shown in your browser's time zone.

> [!NOTE]
>
> These cases are covered on other pages:
>
> * **How close each user is to their 5-hour and 7-day limits**: use the **Usage** bars on the [Users](/docs/government/org-admin/users#reset-usage-limits) page
> * **Usage records sent to your own collector**: see [Compliance and telemetry](/docs/government/config/settings#compliance-and-telemetry)

## Managed and self-managed views

Outside the [**Breakdown**](#breakdown-by-member-product-or-model) tab, the page shows usage for one [kind of seat tier](/docs/government/org-admin/seat-tiers#anthropic-managed-versus-self-managed-tiers) at a time, each in its own view: **Anthropic-managed tiers** or **Self-managed tiers**. Only the **Self-managed tiers** view shows spend figures and the credit panel.

## Credits (self-managed view only)

The credit panel appears if your organization manages its billing account or is the only organization on it. Tenant administrators see the panel even when neither condition holds. The panel displays the **Credits remaining** for the account your organization draws from, with [how much was used and how much expired](/docs/government/org-admin/billing#billing-account) below that figure. A **Low balance** badge appears as the balance runs low, and a **Depleted** badge replaces it when no credits remain. When credits expire within 30 days, the panel also shows [how much expires next and the last day you can use it](/docs/government/org-admin/billing#billing-account), in UTC.
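
If you are working out why someone does or does not see the panel, the visibility rules can be restated as a short check. This is a minimal sketch; the function, its parameters, and the view labels are hypothetical names for illustration, not part of the product.

```python
def shows_credit_panel(view: str, manages_billing: bool,
                       orgs_on_account: int, is_tenant_admin: bool) -> bool:
    """Hypothetical helper that restates the visibility rules on this page."""
    # The panel appears only in the Self-managed tiers view.
    # "self-managed" is an assumed label for that view.
    if view != "self-managed":
        return False
    # Any one of these conditions is enough to show the panel.
    return is_tenant_admin or manages_billing or orgs_on_account == 1


# An owner whose organization shares an account that it does not manage.
print(shows_credit_panel("self-managed", False, 3, False))  # False
```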

The account's 7-day pace is its average daily spend over the trailing 7 days, combined across all of its active organizations. The panel's runway estimate tells you roughly how many days of credit remain at that pace, taking into account any upcoming expiry that the panel shows. A runway that says "until your credits expire" means that your remaining credits will expire before you spend them all.

The **Credit burndown** chart plots your balance, with markers on the days credits were added and the days credits expired. It projects forward at the 7-day pace to the date you are estimated to reach \$0. On the last day you can use the credits shown as expiring, the projection steps down by the amount that would go unspent.
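
A day-by-day version of the projection shows where the step comes from. This is a minimal sketch with a hypothetical function name and made-up amounts, assuming a constant pace and no further top-ups.

```python
from datetime import date, timedelta


def project_burndown(balance: float, pace: float, start: date, unspent: float,
                     last_usable_day: date) -> list[tuple[date, float]]:
    """Hypothetical helper: end-of-day balances until the balance reaches zero."""
    if pace <= 0:
        raise ValueError("pace must be positive for the balance to reach zero")
    points = []
    day = start
    while balance > 0:
        spend = min(pace, balance)
        balance -= spend
        if day == last_usable_day:
            # Step down by the amount of the expiring credits that would go unspent.
            balance = max(0.0, balance - unspent)
        points.append((day, balance))
        day += timedelta(days=1)
    return points


# Illustrative amounts only.
for day, left in project_burndown(500.0, 100.0, date(2025, 3, 1), 100.0, date(2025, 3, 2)):
    print(day, left)
# 2025-03-01 400.0
# 2025-03-02 200.0
# 2025-03-03 100.0
# 2025-03-04 0.0
```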

## Active users

The **Active users** section shows how many distinct people used Claude over fixed periods, as daily, weekly, and monthly active users. A user counts as **active** if Claude answered them at least once in the period.
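
Because the counts are of distinct people, someone who gets many answers still counts once per period. A minimal sketch of that rule, using made-up names and dates:

```python
from datetime import date


def active_users(answers: list[tuple[str, date]], start: date, end: date) -> int:
    """Hypothetical helper: distinct users answered at least once in the period."""
    return len({user for user, day in answers if start <= day <= end})


# Each entry is one answer from Claude: (user, day). Illustrative data only.
answers = [
    ("ana", date(2025, 3, 31)),
    ("ana", date(2025, 3, 31)),  # a second answer does not add a user
    ("ben", date(2025, 3, 27)),
    ("cy", date(2025, 3, 5)),
]
print(active_users(answers, date(2025, 3, 1), date(2025, 3, 31)))  # 3
```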

## Usage

Everything below the **Usage** divider is scoped to a time window that you choose, from **24 hours** to **90 days**. The figures are requests, input tokens, output tokens, and, in the self-managed view, estimated spend. Estimated spend includes input stored or reused through prompt caching. The input token count does not include it, so token counts alone understate cost.
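
A small calculation shows how the gap can arise. The rates, token counts, and category names in this sketch are placeholders, not actual prices or field names.

```python
# Placeholder rates per million tokens. These are not actual prices.
RATES = {"input": 2.0, "output": 10.0, "cache_write": 2.5, "cache_read": 0.25}


def cost(tokens: dict[str, int]) -> float:
    """Hypothetical helper: sum each token category at its placeholder rate."""
    return sum(count * RATES[kind] / 1_000_000 for kind, count in tokens.items())


shown = {"input": 1_000_000, "output": 200_000}  # the counts you see on the page
cached = {"cache_write": 400_000, "cache_read": 8_000_000}  # not in the input count

print(cost(shown))                # 4.0
print(cost({**shown, **cached}))  # 7.0
```

With these placeholder numbers, pricing only the visible token counts misses 3 of the 7 units of spend.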

* The **By product** table breaks usage down by which Claude product it came from (for example, Claude Desktop or Claude Code). Chat and Cowork activity in Claude Desktop is counted together in a single Claude Desktop row. Code sessions in Claude Desktop run on Claude Code, so they are counted in the Claude Code row along with any use of the standalone Claude Code command-line tool.
* The **By model** table lists each model used in the window.
* The **Top users** table lists the users with the most tokens in the window, and each user's figures combine their usage across all products. Up to 100 users are listed individually; beyond that, a note tells you how many more are not listed. If a person moves to another organization, their usage from before the move stays with the organization they left.
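
The grouping rules for the **By product** and **Top users** tables can be sketched as follows. The source labels, record shape, and sample data are hypothetical, and the sketch lowers the 100-user limit to 2 so the cutoff is visible.

```python
from collections import Counter

# Hypothetical source labels mapped to the row they are counted in.
PRODUCT_ROW = {
    "desktop_chat": "Claude Desktop",
    "desktop_cowork": "Claude Desktop",
    "desktop_code": "Claude Code",  # Code sessions run on Claude Code
    "cli": "Claude Code",
}


def summarize(records: list[tuple[str, str, int]], limit: int = 100):
    """Return tokens by product, the top users, and how many users are not listed."""
    by_product, by_user = Counter(), Counter()
    for user, source, tokens in records:
        by_product[PRODUCT_ROW[source]] += tokens
        by_user[user] += tokens  # combined across all products
    top = by_user.most_common(limit)
    return dict(by_product), top, len(by_user) - len(top)


records = [
    ("ana", "desktop_chat", 500),
    ("ana", "desktop_code", 700),
    ("ben", "cli", 900),
    ("cy", "desktop_cowork", 100),
]
products, top, not_listed = summarize(records, limit=2)
print(products)    # {'Claude Desktop': 600, 'Claude Code': 1600}
print(top)         # [('ana', 1200), ('ben', 900)]
print(not_listed)  # 1
```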

## CSV exports

Outside the [**Breakdown**](#breakdown-by-member-product-or-model) tab, the **Download** menu saves the page's usage and credit figures as CSV files. **All** downloads a ZIP archive of the current view, one CSV file per table. The other entries download one table each.

* **What an export covers.** Exports follow the view and the time window you have selected. The menu's **Summary** file has the usage totals for that window. Any credit figures in it are the account's latest, whichever window you select.
* **Credit files.** If you can see the credit panel, the menu also offers two files with their own date ranges. **Credit burndown** lists the account's daily spend for the last 30 days, or 90 days when you select the **90 days** window. **Credit top-ups** lists the credits added to the account.
* **Export context.** The ZIP archive includes an `export_info.csv` file recording the export's context, including when it was made, the organization, the view, the window and its date range, and the time zone the dates are in.
* **Per-user data.** The top users file lists the same users as the **Top users** table, up to 100, and adds each user's ID and account status to the columns shown on screen.
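
For reporting, you may want to load every table from an **All** download at once. This minimal sketch reads each CSV file as plain rows so that it does not depend on column names. The function name and the archive path are placeholders; only the `export_info.csv` file name comes from this page.

```python
import csv
import io
import zipfile
from pathlib import PurePosixPath


def read_export(archive) -> dict[str, list[list[str]]]:
    """Hypothetical helper: map each CSV file name in the ZIP archive to its rows."""
    tables = {}
    with zipfile.ZipFile(archive) as zf:  # accepts a path or a file object
        for name in zf.namelist():
            if not name.endswith(".csv"):
                continue
            with zf.open(name) as raw:
                text = io.TextIOWrapper(raw, newline="")
                tables[PurePosixPath(name).name] = list(csv.reader(text))
    return tables


# Placeholder path. Pass your downloaded file's path instead.
tables = read_export("path/to/your-download.zip")
print(tables["export_info.csv"])
```

Checking `export_info.csv` first helps confirm that two exports share the same view, window, and time zone before you combine them.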

To read usage and estimated cost from a script, use the [Analytics API](/docs/government/org-admin/analytics-api). To list more than the top 100 users, use the [**Breakdown**](#breakdown-by-member-product-or-model) tab or the API.

## Breakdown by member, product, or model

The **Breakdown** tab, next to **Overview**, is in beta. It shows usage and [estimated spend](/docs/government/org-admin/analytics-api#what-the-estimated-cost-covers) by member, product, or model for days you choose, including days more than 90 days back. When you group by **Member**, the tab lists every member with usage.

1. Go to **Usage > Analytics** in the [organization admin portal](/docs/government/org-admin/overview#who-can-access-it) and select **Breakdown**.
2. Set **First day** and **Last day** to a range of up to 31 days.
3. Set **Group by**, **Each row covers**, and **Sort by**, and click **Apply**.
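
To cover a longer period, you can repeat the steps above over consecutive ranges. This sketch splits a period into **First day** and **Last day** pairs of up to 31 days each; the function name is hypothetical.

```python
from datetime import date, timedelta


def breakdown_ranges(first: date, last: date,
                     max_days: int = 31) -> list[tuple[date, date]]:
    """Hypothetical helper: split a period into ranges that do not overlap."""
    ranges = []
    while first <= last:
        # Each range this helper returns spans at most `max_days` calendar days.
        end = min(first + timedelta(days=max_days - 1), last)
        ranges.append((first, end))
        first = end + timedelta(days=1)
    return ranges


for start, end in breakdown_ranges(date(2025, 1, 1), date(2025, 3, 31)):
    print(start, end)
# 2025-01-01 2025-01-31
# 2025-02-01 2025-03-03
# 2025-03-04 2025-03-31
```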

Unlike **Overview**, the **Breakdown** tab uses UTC days, and its figures run one to two hours behind. For the same days, its totals match the Analytics API. To see how both differ from **Overview**, read [When totals differ from the Analytics page](/docs/government/org-admin/analytics-api#when-totals-differ-from-the-analytics-page).
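
The time zone difference alone can move a request from one day to another. A minimal sketch, assuming a browser set to UTC-5 and a made-up request time:

```python
from datetime import datetime, timedelta, timezone

# Assumption: the browser is five hours behind UTC.
browser_tz = timezone(timedelta(hours=-5))

# Illustrative request made at 02:30 UTC.
request_time = datetime(2025, 3, 4, 2, 30, tzinfo=timezone.utc)

utc_day = request_time.date()                             # day used by Breakdown
browser_day = request_time.astimezone(browser_tz).date()  # day in the browser's zone

print(utc_day)      # 2025-03-04
print(browser_day)  # 2025-03-03
```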

The **Members with usage** tile counts up to 10,000 members with any usage, including members who only opened Claude Desktop. The [Active users](#active-users) section leaves those members out, covers different periods, and shows one [kind of tier](#managed-and-self-managed-views) at a time, so the two counts can differ.
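
Even over identical days, the two counts can diverge. This sketch holds the period fixed to isolate the other two differences; the event labels, tier labels, and members are hypothetical.

```python
# Hypothetical events within one period: (member, kind of tier, event).
events = [
    ("ana", "self-managed", "answered"),
    ("ben", "self-managed", "opened_desktop"),  # usage, but no answer from Claude
    ("cy", "anthropic-managed", "answered"),
]


def members_with_usage(events, cap: int = 10_000) -> int:
    """Distinct members with any event, across both kinds of tier, up to the cap."""
    return min(len({member for member, _, _ in events}), cap)


def active_in_view(events, view: str) -> int:
    """Distinct members of one kind of tier whom Claude answered at least once."""
    return len({m for m, tier, event in events if tier == view and event == "answered"})


print(members_with_usage(events))              # 3
print(active_in_view(events, "self-managed"))  # 1
```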

Click **Download CSV** to save up to 50,000 rows of the table.