# Analytics API
Source: https://claude.com/docs/government/org-admin/analytics-api

The Analytics API returns your organization's token usage and estimated cost by day, hour, member, product, or model.

> **Who this is for:** Organization owners and the teams who need their organization's usage and estimated cost in their own tools.

The Analytics API is a read-only HTTP API that returns your organization's token usage and estimated cost, from the same metering as the [Analytics](/docs/government/org-admin/analytics) page. It can return figures for each member, with the member's name and email address. It doesn't return conversation content, files, or anything your users type into Claude.

## Get access to the Analytics API

The API is off by default. To start using it:

1. Go to **Settings > Config** in the [organization admin portal](/docs/government/org-admin/overview#who-can-access-it), expand **Analytics API** under **Admin Console**, turn on its switch, and click **Save changes**.
2. [Create an admin API key](/docs/government/org-admin/admin-api-keys#create-a-key) with **Usage and cost reports** selected.

A key from the organization admin portal reads only its own organization, so to cover several organizations, create a key in each. A tenant administrator can also create a [tenant usage key](/docs/government/tenant-admin/usage-keys) that reads usage across organizations, by whole UTC days and without members.

If **Analytics API** is marked [**Locked by your tenant**](/docs/government/config/overview#locks), only a tenant administrator can change it.

## Send a request to the Analytics API

Send a GET request to one of these paths on your Claude for Government host, which is the domain name in the address of your organization admin portal:

* `/gateway-api/v1/organizations/analytics/usage` for token usage
* `/gateway-api/v1/organizations/analytics/cost` for estimated cost

Send your admin API key in the `x-api-key` header. Every request also needs the `anthropic-beta` header while the API is in beta. This request returns token usage for each model:

```http
GET https://<claude-for-government-host>/gateway-api/v1/organizations/analytics/usage?starting_at=2026-10-31T00:00:00Z&ending_at=2026-11-07T00:00:00Z&group_by[]=model
x-api-key: <your-admin-api-key>
anthropic-beta: analytics-usage-cost-2026-08-24
```

A response can take close to a minute, so set your client's timeout to at least 60 seconds.
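The same request can be built with Python's standard library. This is a minimal sketch: the paths, headers, and beta value come from this page, while the function names, the 90-second timeout, the host, and the key are hypothetical.

```python
import json
import urllib.request

BETA = "analytics-usage-cost-2026-08-24"  # value from the example request


def build_request(host: str, api_key: str, report: str, query: str) -> urllib.request.Request:
    """Hypothetical helper: build a GET request for the usage or cost report."""
    if report not in ("usage", "cost"):
        raise ValueError("report must be 'usage' or 'cost'")
    url = f"https://{host}/gateway-api/v1/organizations/analytics/{report}?{query}"
    # The key goes in x-api-key, not in an Authorization header.
    headers = {"x-api-key": api_key, "anthropic-beta": BETA}
    return urllib.request.Request(url, headers=headers, method="GET")


def send(request: urllib.request.Request, timeout: float = 90.0) -> dict:
    """Hypothetical helper: send the request and decode the JSON body.

    The 90-second default is an assumption that stays above the 60-second minimum.
    """
    with urllib.request.urlopen(request, timeout=timeout) as response:
        return json.load(response)


# Hypothetical host and key. Nothing is sent until you call send(request).
request = build_request(
    "claude-gov.example.com",
    "example-admin-key",
    "usage",
    "starting_at=2026-10-31T00:00:00Z&ending_at=2026-11-07T00:00:00Z&group_by[]=model",
)
print(request.full_url)
```

In your own tool, read the key from a secret store or an environment variable instead of writing it in the source.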

To copy your full address and a sample curl command, go to **Settings > Admin API keys** in the [organization admin portal](/docs/government/org-admin/overview#who-can-access-it) and find **Calling the Analytics API**.

### Query parameters

The `/usage` and `/cost` paths accept these parameters. To give a parameter that ends in `[]` several values, repeat it, as in `products[]=desktop&products[]=m365`. With curl, add `--globoff` so that it doesn't interpret the `[]`.

| Parameter | Description |
| - | - |
| `starting_at` | Required. The start of the range, as an RFC 3339 timestamp with a UTC offset, such as `2026-10-01T00:00:00Z`. It can't be before July 1, 2026, or more than 365 days ago. |
| `ending_at` | The end of the range, which is excluded, so `2026-11-01T00:00:00Z` makes October 31 the last day. At most 31 days after `starting_at`. Without it, the range ends at the current time or 31 days after `starting_at`, whichever is earlier. Required with `time_bucket_width`. |
| `time_bucket_width` | Splits the rows by UTC day (`1d`) or hour (`1h`). Without it, a row covers the whole range. |
| `group_by[]` | Splits the rows by any of `actor` (the member), `product`, and `model`. Without it, a row is a total. |
| `products[]` | Returns only usage of these products: `desktop` for Claude Desktop, `claude_code` for Claude Code, or `m365` for Claude for Microsoft 365, as in the Analytics page's [**By product**](/docs/government/org-admin/analytics#usage) table. |
| `models[]` | Returns only usage of these models, named as in the response. Up to 100. |
| `actor_ids[]` | Returns only usage by these members, given by the `user_id` in the response. Up to 100. |
| `exclude_deleted_users` | `true` leaves out the usage of members who are now deactivated or in another organization, so totals drop. Requires `group_by[]=actor`. |
| `order_by` | What to sort by. For usage, `total_tokens` (the default), `output_tokens`, `uncached_input_tokens`, or `requests`. For cost, `amount`. For either, `time`, which takes effect only with `time_bucket_width`. |
| `order` | `desc` (the default) or `asc`. For rows in date order, use `order_by=time` and `order=asc`. |
| `limit` | Rows per page, from 1 to 1000. The default is 1000. |
| `page` | The `next_page` value from the page before. See [Read every page of results](#read-every-page-of-results). |
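Because one request covers at most 31 days, a longer period needs several requests. This sketch splits a period into windows and builds one query string for each, repeating the `[]` parameters. The function names and dates are hypothetical.

```python
from datetime import datetime, timedelta, timezone
from urllib.parse import urlencode

MAX_RANGE = timedelta(days=31)  # longest range one request can cover


def windows(start: datetime, end: datetime):
    """Hypothetical helper: yield back-to-back ranges of at most 31 days."""
    while start < end:
        stop = min(start + MAX_RANGE, end)
        yield start, stop
        start = stop  # ending_at is excluded, so windows don't overlap


def build_query(start: datetime, end: datetime, **lists) -> str:
    """Hypothetical helper: each keyword becomes a repeated name[] parameter."""
    fmt = "%Y-%m-%dT%H:%M:%SZ"
    pairs = [
        ("starting_at", start.astimezone(timezone.utc).strftime(fmt)),
        ("ending_at", end.astimezone(timezone.utc).strftime(fmt)),
    ]
    for name, values in lists.items():
        pairs.extend((f"{name}[]", value) for value in values)
    # Keep brackets and colons literal, as in the examples on this page.
    return urlencode(pairs, safe="[]:")


# Hypothetical period: October 1 through November 14.
period_start = datetime(2026, 10, 1, tzinfo=timezone.utc)
period_end = datetime(2026, 11, 15, tzinfo=timezone.utc)
queries = [
    build_query(start, stop, group_by=["model"], products=["desktop", "m365"])
    for start, stop in windows(period_start, period_end)
]
for query in queries:
    print(query)
```

Converting both timestamps to UTC and ending them in `Z` means the URL never contains a `+` that needs escaping.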

A misspelled model or member ID returns no rows, not an error.
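One way to notice a typo is to compare the values you filtered on with the values that came back. This sketch assumes the request used `group_by[]=model`, so each row names its model. The function name and the misspelled model are hypothetical.

```python
def unmatched_models(requested: list, rows: list) -> list:
    """Hypothetical helper: return requested models that have no row."""
    seen = {row["group"]["model"] for row in rows}
    return sorted(set(requested) - seen)


# Shortened sample row; the second requested name is a deliberate typo.
rows = [{"group": {"product": None, "model": "claude-sonnet-5-5", "actor": None}}]
missing = unmatched_models(["claude-sonnet-5-5", "claude-sonet-5-5"], rows)
print(missing)  # ['claude-sonet-5-5']
```

A correctly spelled model with no usage in the range also has no row, so treat the result as a list to check, not as proof of a typo.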

Daily rows run from midnight to midnight UTC, whatever offset you send. The API rounds both ends of the range down, to midnight UTC for daily rows and to the hour otherwise. To include today in daily rows, set `ending_at` to tomorrow's date at `00:00:00Z`.
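To predict the range the API uses, you can apply the same rounding yourself. This is a sketch of the rule as described here, not the API's own code. The function names and the sample time are hypothetical, and "tomorrow" is assumed to mean the next UTC date.

```python
from datetime import datetime, timedelta, timezone


def effective_bound(moment: datetime, daily: bool) -> datetime:
    """Hypothetical helper: round down to midnight UTC (daily) or to the hour."""
    hour = moment.astimezone(timezone.utc).replace(minute=0, second=0, microsecond=0)
    return hour.replace(hour=0) if daily else hour


def ending_at_including_today(now: datetime) -> datetime:
    """Hypothetical helper: midnight UTC at the start of the next UTC date."""
    return effective_bound(now, daily=True) + timedelta(days=1)


# Hypothetical time: 21:45 on November 6 at UTC-5 is already November 7 in UTC.
moment = datetime(2026, 11, 6, 21, 45, tzinfo=timezone(timedelta(hours=-5)))
print(effective_bound(moment, daily=True).isoformat())   # 2026-11-07T00:00:00+00:00
print(effective_bound(moment, daily=False).isoformat())  # 2026-11-07T02:00:00+00:00
print(ending_at_including_today(moment).isoformat())     # 2026-11-08T00:00:00+00:00
```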

## Read the response

Each row in `data` covers one period and one combination of the fields you group by. A day, hour, member, product, or model with no usage has no row. Count a missing row as zero if its period ends at or before `data_refreshed_at`. This is a response to the [example request](#send-a-request-to-the-analytics-api), shortened to one row and three of the `group` fields:

```json
{
  "data": [
    {
      "starting_at": "2026-10-31T00:00:00Z",
      "ending_at": "2026-11-07T00:00:00Z",
      "group": {
        "product": null,
        "model": "claude-sonnet-5-5",
        "actor": null
      },
      "usage": {
        "uncached_input_tokens": 297877,
        "cache_creation": {
          "ephemeral_1h_input_tokens": 0,
          "ephemeral_5m_input_tokens": 458327
        },
        "cache_read_input_tokens": 5718706,
        "output_tokens": 166493,
        "total_tokens": 6641403,
        "server_tool_use": {
          "web_search_requests": 0
        },
        "requests": 124
      }
    }
  ],
  "has_more": false,
  "next_page": null,
  "data_refreshed_at": "2026-11-07T04:00:00Z"
}
```
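The rule for missing rows can be sketched as follows, assuming a usage request with `time_bucket_width=1d` and no `group_by[]`, so there is at most one row per day. The function names and the sample figures are hypothetical.

```python
from datetime import datetime, timedelta, timezone


def parse(timestamp: str) -> datetime:
    # Replace Z so that Python versions before 3.11 can parse the timestamp.
    return datetime.fromisoformat(timestamp.replace("Z", "+00:00"))


def daily_totals(response: dict, start: datetime, days: int) -> dict:
    """Hypothetical helper: total tokens per day, with None for 'not known yet'."""
    refreshed = response["data_refreshed_at"]
    cutoff = parse(refreshed) if refreshed else None
    reported = {parse(row["starting_at"]): row["usage"]["total_tokens"] for row in response["data"]}
    totals = {}
    for offset in range(days):
        day = start + timedelta(days=offset)
        if day in reported:
            value = reported[day]
        elif cutoff is not None and day + timedelta(days=1) <= cutoff:
            value = 0  # the whole day is covered, so no row means no usage
        else:
            value = None  # the figures don't cover the whole day yet
        totals[day.date().isoformat()] = value
    return totals


# Made-up, shortened response with one row.
sample = {
    "data": [{"starting_at": "2026-11-05T00:00:00Z", "usage": {"total_tokens": 1200}}],
    "data_refreshed_at": "2026-11-07T04:00:00Z",
}
totals = daily_totals(sample, datetime(2026, 11, 5, tzinfo=timezone.utc), 3)
print(totals)  # {'2026-11-05': 1200, '2026-11-06': 0, '2026-11-07': None}
```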

A row from `/cost` has `cost` in place of `usage`. This one, shortened the same way, is from a request with `group_by[]=actor`:

```json
{
  "starting_at": "2026-10-31T00:00:00Z",
  "ending_at": "2026-11-07T00:00:00Z",
  "group": {
    "product": null,
    "model": null,
    "actor": {
      "type": "user_actor",
      "user_id": "usr_00000000-0000-0000-0000-000000000000",
      "name": "Carol Demo",
      "email_address": "carol@agency.example.com",
      "deleted": false
    }
  },
  "cost": {
    "currency": "USD",
    "amount": "288.678000",
    "list_amount": "288.678000",
    "requests": 73
  }
}
```

`amount` is in US cents, so `"288.678000"` is about \$2.89.
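Because `amount` is a string with fractions of a cent, a decimal type avoids floating-point error. In this sketch, the function name and the half-up rounding are assumptions.

```python
from decimal import ROUND_HALF_UP, Decimal


def total_dollars(amounts: list) -> Decimal:
    """Hypothetical helper: add amounts in cents, then round once to dollars and cents."""
    cents = sum((Decimal(amount) for amount in amounts), Decimal(0))
    # Half-up rounding is an assumption; use your finance team's rule.
    return (cents / 100).quantize(Decimal("0.01"), rounding=ROUND_HALF_UP)


print(total_dollars(["288.678000"]))  # 2.89
```

Adding first and rounding last keeps small rows from being rounded away one at a time.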

The usage and cost responses have these fields.

| Field | Description |
| - | - |
| `starting_at`, `ending_at` | The period the row covers, in UTC. |
| `group` | What the row is split by. A field is `null` if you don't group by it, or if the usage has no value for it. The fields in `group` that the examples leave out are `null`. |
| `group.actor` | The member. `deleted` is `true` once a member is deactivated or moved to another organization. After a move, `name` and `email_address` are `null`, and `user_id` stays. |
| `uncached_input_tokens` | Input tokens neither read from nor written to the prompt cache. |
| `cache_creation` | Input tokens written to the prompt cache, split into 5-minute and 1-hour cache writes. |
| `cache_read_input_tokens` | Input tokens read from the prompt cache. |
| `output_tokens` | Tokens that Claude generated. |
| `total_tokens` | Input and output tokens together, including input written to or read from the prompt cache. |
| `server_tool_use` | `web_search_requests` is `0`. |
| `requests` | Requests that reached Claude, including ones that were canceled or that ended in an error. |
| `amount`, `list_amount` | Estimated cost in US cents, as a string. `list_amount` equals `amount`. |
| `has_more`, `next_page` | Whether more rows remain, and the value of `page` that reads them. See [Read every page of results](#read-every-page-of-results). |
| `data_refreshed_at` | The time the figures run up to, as described under [How current the figures are](#how-current-the-figures-are). |
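The token fields add up to `total_tokens`, which this sketch checks against the example usage row. The sum follows the field descriptions and that example, and the function name is hypothetical.

```python
def token_breakdown(usage: dict) -> dict:
    """Hypothetical helper: split a usage object into input and output totals."""
    cache_writes = sum(usage["cache_creation"].values())  # 5-minute plus 1-hour writes
    input_tokens = (
        usage["uncached_input_tokens"] + cache_writes + usage["cache_read_input_tokens"]
    )
    return {
        "input": input_tokens,
        "output": usage["output_tokens"],
        "total": input_tokens + usage["output_tokens"],
    }


# Figures from the example usage response.
usage = {
    "uncached_input_tokens": 297877,
    "cache_creation": {"ephemeral_1h_input_tokens": 0, "ephemeral_5m_input_tokens": 458327},
    "cache_read_input_tokens": 5718706,
    "output_tokens": 166493,
    "total_tokens": 6641403,
}
breakdown = token_breakdown(usage)
print(breakdown)  # {'input': 6474910, 'output': 166493, 'total': 6641403}
```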

### What the estimated cost covers

`amount` covers usage on [self-managed tiers](/docs/government/org-admin/seat-tiers#anthropic-managed-versus-self-managed-tiers). It is an estimate, not your invoice.

> [!NOTE]
>
> **Anthropic-managed tiers.** If your agency buys seats, usage on those tiers is covered by the seat price, so it adds `0` to `amount`. The API's token and request figures still include it.

### When totals differ from the Analytics page

For the same UTC days, the API's totals match those on the [Analytics](/docs/government/org-admin/analytics) page's [**Breakdown**](/docs/government/org-admin/analytics#breakdown-by-member-product-or-model) tab. The page's other totals can differ for these reasons:

* **Seat tiers**: the API counts [Anthropic-managed and self-managed tiers](/docs/government/org-admin/seat-tiers#anthropic-managed-versus-self-managed-tiers) together, and the other totals show one kind at a time.
* **Cached input**: `total_tokens` includes input written to or read from the prompt cache. Outside the **Breakdown** tab, the page's input tokens leave it out, as `uncached_input_tokens` does.
* **Time**: the other totals follow your browser's time zone and include the latest usage.
* **Shared billing accounts**: the **Credit burndown** chart and its CSV file combine the spend of all organizations on the [billing account](/docs/government/overview#billing-accounts), excluding deactivated organizations.
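To remove the time zone difference from a comparison, you can request the UTC range that matches a local calendar day. This sketch assumes a time zone whose offset is a whole number of hours, because the API rounds the range down to the hour. The function name, date, and offset are hypothetical.

```python
from datetime import date, datetime, time, timedelta, timezone, tzinfo


def local_day_as_utc_range(day: date, zone: tzinfo) -> tuple:
    """Hypothetical helper: starting_at and ending_at for one local calendar day."""
    fmt = "%Y-%m-%dT%H:%M:%SZ"
    # Build each local midnight separately, then convert both to UTC.
    start = datetime.combine(day, time.min, tzinfo=zone)
    end = datetime.combine(day + timedelta(days=1), time.min, tzinfo=zone)
    return (
        start.astimezone(timezone.utc).strftime(fmt),
        end.astimezone(timezone.utc).strftime(fmt),
    )


# Hypothetical browser time zone with a fixed offset of UTC-5.
utc_range = local_day_as_utc_range(date(2026, 11, 5), timezone(timedelta(hours=-5)))
print(utc_range)  # ('2026-11-05T05:00:00Z', '2026-11-06T05:00:00Z')
```

Send this range without `time_bucket_width`, or with `1h`, because `1d` rounds both ends to midnight UTC. The other differences in the list still apply.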

### How current the figures are

The figures are one to two hours behind, and run up to `data_refreshed_at`. For example, a request sent at 15:30 UTC returns usage up to 14:00. When a row's `ending_at` is later than `data_refreshed_at`, the row covers only part of its period, so read it again later. When `data_refreshed_at` is `null`, no usage in the range is available yet.

A request to Claude is counted only when it ends, but it is added to the hour in which it started, so an hour's figures can still rise after you read them.
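If you keep the figures in your own store, one approach is to overwrite a row each time you read it instead of adding to it. This sketch does that and lists the rows that cover only part of their period. The function names, the key layout, and the sample figures are hypothetical.

```python
from datetime import datetime


def parse(timestamp: str) -> datetime:
    # Replace Z so that Python versions before 3.11 can parse the timestamp.
    return datetime.fromisoformat(timestamp.replace("Z", "+00:00"))


def row_key(row: dict) -> tuple:
    """Hypothetical key: the period plus the fields the row is grouped by."""
    group = row["group"]
    actor = group.get("actor")
    return (
        row["starting_at"],
        row["ending_at"],
        group.get("product"),
        group.get("model"),
        actor["user_id"] if actor else None,
    )


def merge(store: dict, response: dict) -> list:
    """Hypothetical helper: overwrite stored rows and return keys of partial rows."""
    refreshed = response["data_refreshed_at"]
    partial = []
    for row in response["data"]:
        key = row_key(row)
        store[key] = row["usage"]  # replace, so a second read isn't counted twice
        if refreshed is None or parse(row["ending_at"]) > parse(refreshed):
            partial.append(key)
    return partial


def sample(tokens: int, refreshed: str) -> dict:
    """Made-up, shortened response with one daily row."""
    row = {
        "starting_at": "2026-11-07T00:00:00Z",
        "ending_at": "2026-11-08T00:00:00Z",
        "group": {"product": None, "model": None, "actor": None},
        "usage": {"total_tokens": tokens},
    }
    return {"data": [row], "data_refreshed_at": refreshed}


store = {}
first = merge(store, sample(500, "2026-11-07T14:00:00Z"))
second = merge(store, sample(900, "2026-11-08T02:00:00Z"))
print(len(first), len(second), len(store))  # 1 0 1
```

Rows that aren't partial can still rise when a long request ends, so it is worth reading the most recent hours again as well.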

### Read every page of results

While `has_more` is `true`, send the same request again with `page` set to the value of `next_page`. Without `page`, you get the first page again. Keep the other parameters unchanged, except `limit`, which you can change between pages.

For example, this query reads every member's usage for October, 1,000 members at a time:

```text
?group_by[]=actor&limit=1000&starting_at=2026-10-01T00:00:00Z&ending_at=2026-11-01T00:00:00Z
```

For the next 1,000, add `&page=` and the value of `next_page`.
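The paging loop can be sketched as follows. `read_all` and `fetch` are hypothetical: `fetch` stands for your own function that sends the request and returns the decoded JSON. The `next_page` value in the sample is made up.

```python
def read_all(fetch, params: list):
    """Hypothetical helper: yield every row, one page at a time.

    params is a list of (name, value) pairs, so repeated names are kept.
    """
    page = None
    while True:
        # Resend the same parameters, adding page after the first request.
        query = params + ([("page", page)] if page is not None else [])
        body = fetch(query)
        yield from body["data"]
        if not body["has_more"]:
            return
        page = body["next_page"]


# Stand-in for the API, keyed by a made-up page value.
PAGES = {
    None: {"data": [{"row": 1}, {"row": 2}], "has_more": True, "next_page": "sample-page-2"},
    "sample-page-2": {"data": [{"row": 3}], "has_more": False, "next_page": None},
}


def fake_fetch(query: list) -> dict:
    return PAGES[dict(query).get("page")]


params = [
    ("group_by[]", "actor"),
    ("limit", "1000"),
    ("starting_at", "2026-10-01T00:00:00Z"),
    ("ending_at", "2026-11-01T00:00:00Z"),
]
rows = list(read_all(fake_fetch, params))
print(len(rows))  # 3
```

Sending a fixed `ending_at` keeps the range identical from one page to the next. URL-encode the `page` value when you build the address.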

## Rate limits

Across all its keys, an organization can send about 60 requests per minute and have four in progress at the same time. A request over either limit returns a 429 error.
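A client can stay under both limits by spacing out its requests and capping how many run at once. This is a minimal sketch for threads in one process, and the `Throttle` class is hypothetical.

```python
import threading
import time


class Throttle:
    """Hypothetical helper: evenly spaced starts plus a cap on concurrent requests."""

    def __init__(self, per_minute: int = 60, concurrent: int = 4):
        self._interval = 60.0 / per_minute
        self._slots = threading.BoundedSemaphore(concurrent)
        self._lock = threading.Lock()
        self._next_start = 0.0

    def __enter__(self):
        self._slots.acquire()  # wait until one of the concurrent slots is free
        with self._lock:
            now = time.monotonic()
            start = max(now, self._next_start)
            self._next_start = start + self._interval  # reserve the next start time
        time.sleep(start - now)
        return self

    def __exit__(self, *exc_info):
        self._slots.release()


throttle = Throttle()
with throttle:
    pass  # send one request here
```

The limits apply to the whole organization, so if several tools call the API, give each one a share of the budget.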

## Troubleshoot errors

An error response is JSON. Its `error` object has a `message`, and can have a `code` and a `request_id` to give your Anthropic representative.

| Status | Message or code | What to do |
| - | - | - |
| 400 | `The analytics API is not enabled for this organization.` | Turn on the [**Analytics API**](/docs/government/config/settings#analytics-api) setting. |
| 400 | `beta_header_required` | Send the `anthropic-beta` header. |
| 400 | `Extra inputs are not permitted` | Check the name of the parameter, including its `[]`. |
| 400 | `must be an RFC 3339 timestamp with a UTC offset` | Use the form `2026-10-01T00:00:00Z`. If you build the URL yourself, write a `+` in an offset as `%2B`. |
| 400 | `cursor_param_mismatch` | Start again from the first page, without `page`. |
| 400 | `query_too_large` | Use a shorter range. |
| 401 | `x-api-key header is required` | Send the key in the `x-api-key` header. A key sent as `Authorization: Bearer` isn't read, so set the header yourself if your client or SDK sends only that. |
| 401 | `invalid or revoked admin API key` | Check the key, or [create a new one](/docs/government/org-admin/admin-api-keys#create-a-key). [Deactivating an organization](/docs/government/tenant-admin/organizations#deactivating-an-organization) revokes its keys. |
| 403 | `missing_scope` for `read:analytics` | Use a key from the organization's **Admin API keys** page that was created with **Usage and cost reports**. For a key from the tenant admin portal, see [Tenant usage keys](/docs/government/tenant-admin/usage-keys). |
| 403 or 404 | `missing_scope` for `read:compliance_activities`, or `no such Compliance API endpoint` | The request went to the Compliance API's address, so a new key won't help. Send it to the [Analytics API's address](#send-a-request-to-the-analytics-api). |
| 403 | `tenant_restriction_violation` | See [Tenant restrictions](/docs/government/tenant-admin/tenant-restrictions). |
| 404 | `no such Analytics API endpoint` | Use a path that ends in `/usage` or `/cost`. |
| 414 | `Request URL is over 8 KiB or has more than 256 query parameters` | Send fewer values, in several requests. |
| 429 or 503 | `rate_limited`, `too_many_in_flight`, or `reports_unavailable` | Wait the number of seconds in the `Retry-After` header and try again. |
| 504 | `query_timeout` | Use a shorter range, or group by fewer fields. |
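In the table, only 429 and 503 call for sending the same request again, so a client can retry those and report the rest. In this sketch, `call` stands for your own function that returns the status, headers, and decoded body. The names, the attempt limit, the fallback wait, and the sample responses are hypothetical.

```python
import time

RETRYABLE = (429, 503)
FALLBACK_WAIT = 5  # assumed wait in seconds if Retry-After is missing


class AnalyticsError(Exception):
    """Hypothetical error type that keeps the fields of the error object."""

    def __init__(self, status: int, error: dict):
        super().__init__(f"{status}: {error.get('message')}")
        self.status = status
        self.code = error.get("code")  # can be absent
        self.request_id = error.get("request_id")  # can be absent


def call_with_retry(call, attempts: int = 5, sleep=time.sleep) -> dict:
    """Hypothetical helper: retry 429 and 503, raise on any other error."""
    for attempt in range(1, attempts + 1):
        status, headers, body = call()
        if status == 200:
            return body
        if status in RETRYABLE and attempt < attempts:
            sleep(float(headers.get("Retry-After", FALLBACK_WAIT)))
            continue
        raise AnalyticsError(status, body.get("error", {}))
    raise ValueError("attempts must be at least 1")


# Made-up responses: rate limited once, then a success.
responses = iter([
    (429, {"Retry-After": "2"}, {"error": {"message": "sample message", "code": "rate_limited"}}),
    (200, {}, {"data": [], "has_more": False}),
])
waits = []  # record the waits instead of sleeping
result = call_with_retry(lambda: next(responses), sleep=waits.append)
print(waits)  # [2.0]
```

Log `request_id` when it is present so that you can give it to your Anthropic representative.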