# Billing
Source: https://claude.com/docs/government/org-admin/billing

See the balance your organization spends from, the spend caps set on it, and its seats, and learn what happens as the billing account's balance runs low.

> **Who this is for:** Organization owners who want to see the balance their organization spends from, any spend caps set on it, and its seat allocation.

A **billing account** is the funding pool that pays for one or more organizations in your tenant. Your organization's usage on [self-managed seat tiers](/docs/government/org-admin/seat-tiers#anthropic-managed-versus-self-managed-tiers) draws directly from this account's balance, and Anthropic adds credit to the account.

> [!NOTE]
>
> The **Billing** tab appears in the navigation when the billing account is active and your own organization is active on it. Funding is arranged with Anthropic by your tenant administrators; contact them about credits or spend caps.

## Billing account

The page shows the account's available balance if your organization uses self-managed seat tiers and either manages the account or is the only organization on it. Otherwise it says why no balance is shown. The balance is shared by every organization the account funds. Your organization's usage is shown on the [Analytics](/docs/government/org-admin/analytics) page.
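
The visibility rule combines three conditions, so it can help to see it written as a single check. The following is a minimal sketch, not the portal's actual code; the function name `shows_balance` and its parameters are hypothetical.

```python
# Hypothetical helper: the name and parameters are illustrative only.
def shows_balance(
    uses_self_managed_tiers: bool,
    manages_account: bool,
    orgs_on_account: int,
) -> bool:
    """Return True when the Billing page would show the available balance."""
    is_only_org = orgs_on_account == 1
    # Self-managed tiers are always required; either remaining condition is enough.
    return uses_self_managed_tiers and (manages_account or is_only_org)


print(shows_balance(True, False, 1))  # True: the only organization on the account
print(shows_balance(True, False, 3))  # False: shared account managed elsewhere
print(shows_balance(False, True, 1))  # False: no self-managed seat tiers
```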

Under the balance, the page shows:

* **Used and expired.** How much was used and how much expired unspent since credit was last added, for example "\$20,000.00 used (5%) · \$280,000.00 expired". These two amounts plus the available balance add up to the total shown beside the balance, and both amounts return to zero the next time credit is added. The bar's length shows only what was used, and its color follows the spend alerts.
* **Expiring next.** Shown when credits expire within 30 days: how much expires next and the last day (in UTC) you can use it, for example "\$5,000.00 expires on Mar 31, 2027".
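
The first item above can be checked against the example figures. This is a minimal sketch with a balance of \$100,000.00 (an illustrative value). The name `summarize` is hypothetical.

```python
from decimal import Decimal


# Hypothetical helper: the name and parameters are illustrative only.
def summarize(balance: Decimal, used: Decimal, expired: Decimal) -> Decimal:
    """Return the total for the period since credit was last added."""
    return balance + used + expired


# The 100,000 balance is an illustrative value.
total = summarize(
    balance=Decimal("100000"), used=Decimal("20000"), expired=Decimal("280000")
)
print(f"${total:,.2f} total")  # $400,000.00 total
```

With these figures, a short bar does not always mean a large balance: only \$20,000.00 was used, but most of the total has expired.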

The page also shows the [spend caps](/docs/government/tenant-admin/credits#how-billing-works) currently set on your organization. These caps are set by your tenant administrator and cannot be changed here. A cap of \$0 pauses your organization's spending from the account.

When the account's balance runs low, and again when it runs out and requests are refused, a spend-alert banner appears on every page of the organization admin portal and an email is sent to your organization's Owners and Primary Owners. If your organization can see the balance, the banner and the email both state what percentage of the credits is left, not counting credits that expired. The banner stays in place until Anthropic adds more credits to the account.

People on Anthropic-managed seat tiers keep working when the balance runs out, so [moving someone to one of those tiers](/docs/government/org-admin/users#assigning-a-seat-tier) gets them working again. An organization that has only Anthropic-managed seat tiers gets neither the banner nor the email, so you can also clear the banner by moving everyone to those tiers and [deleting your self-managed tiers](/docs/government/org-admin/seat-tiers#deleting-a-tier).
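
The alert rules can be sketched as follows, to show who is alerted. This is a minimal sketch. The function name, message wording, and amounts are hypothetical. `percent_left` (the percentage of credits left, not counting credits that expired) is passed in as a value, and `running_low` is passed in as a flag because this page does not state the threshold.

```python
from decimal import Decimal
from typing import Optional


# Hypothetical helper: the message wording is illustrative only.
def alert_message(
    has_self_managed_tiers: bool,
    can_see_balance: bool,
    balance: Decimal,
    percent_left: Decimal,
    running_low: bool,
) -> Optional[str]:
    """Return the alert text, or None when no alert applies."""
    if not has_self_managed_tiers:
        return None  # only Anthropic-managed tiers: no banner and no email
    if balance <= 0:
        message = "Balance has run out"
    elif running_low:
        message = "Balance running low"
    else:
        return None
    if can_see_balance:
        message += f": {percent_left:.0f}% left"
    return message


print(alert_message(True, True, Decimal("12000"), Decimal("10"), True))
# Balance running low: 10% left
print(alert_message(True, False, Decimal("12000"), Decimal("10"), True))
# Balance running low
print(alert_message(False, False, Decimal("0"), Decimal("0"), True))
# None
```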

## Seats

The **Seats** section shows the seats allocated to your organization. Whoever manages the billing account can change them:

* **Your tenant administrators manage the account.** Ask a tenant administrator.
* **Your organization manages the account.** A Primary Owner sees the account's seat pool here. Enter the number you want for each tier and click **Save**. The change takes effect immediately.
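
The two cases above amount to a short decision about where a seat change is made. This is a minimal sketch, assuming that when your organization manages the account, only a Primary Owner can edit seats on this page. The function name `seat_change_action` and its parameters are hypothetical.

```python
# Hypothetical helper: the name and parameters are illustrative only.
def seat_change_action(org_manages_account: bool, is_primary_owner: bool) -> str:
    """Return the step to take to change your organization's seat allocation."""
    if not org_manages_account:
        # Tenant administrators manage the account, whatever your own role is.
        return "Ask a tenant administrator"
    if is_primary_owner:
        return "Enter the number for each tier and click Save"
    # Assumption: other roles cannot edit the seat pool themselves.
    return "Ask a Primary Owner"


print(seat_change_action(False, True))  # Ask a tenant administrator
print(seat_change_action(True, True))   # Enter the number for each tier and click Save
```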

If a save is refused, see [Change seat allocations](/docs/government/tenant-admin/seats#change-seat-allocations). For who is seated when seats are added, see [How seats are assigned automatically](/docs/government/org-admin/seats#how-seats-are-assigned-automatically).