# Compliance API
Source: https://claude.com/docs/government/org-admin/compliance-api

Stream your organization's audit events into a SIEM or log management system.

> **Who this is for:** Organization owners, tenant administrators, and the security or compliance teams who connect Claude for Government to their agency's log management or SIEM platform.

The Compliance API is a read-only HTTP endpoint that lets your security tools pull a continuous feed of audit events covering administrative activity across your organization, such as sign-ins, role changes, key creations, and seat assignments. A scheduled job can poll the endpoint and forward each event to a SIEM such as Splunk or Microsoft Sentinel.

The API is available to every Claude for Government organization by default. Because it is read-only, a compromised key cannot change anything in your organization.

## Managing API keys

Create the key in the portal that covers the events you want:

* **One organization**: go to **Settings > Admin API keys** in the [organization admin portal](/docs/government/org-admin/overview#who-can-access-it) and [create a key](/docs/government/org-admin/admin-api-keys#create-a-key) with **Compliance activity feed** selected. It returns events for that organization only, regardless of who holds the key.
* **Every organization in your tenant**: go to **Settings > Admin API keys** in the [tenant admin portal](/docs/government/tenant-admin/overview), which only tenant administrators can open. Select **Compliance activity feed** under **This key can read**, enter a name, click **Create key**, and copy the key before you click **Done**. If the portal shows **Settings > Compliance API keys** instead, a new key there needs only a name. The key returns events for every organization in the tenant, together with tenant-level activity such as changes to single sign-on, to the list of tenant administrators, and to tenant-wide settings.

Both kinds of key are shown only once, never expire, and are [rotated and revoked](/docs/government/org-admin/admin-api-keys#rotate-or-revoke-a-key) the same way, each on the page where it was created.

## Calling the API

Send a GET request to your Claude for Government host followed by the fixed path `/gateway-api/v1/compliance/activities`, with your key in the `x-api-key` header. The Claude for Government host is the domain name in the address of your organization admin portal. If you are unsure of it, ask your Anthropic representative.

```http theme={null}
GET https://<claude-for-government-host>/gateway-api/v1/compliance/activities?since=<start-time>&limit=500
x-api-key: <your-compliance-api-key>
```
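
The same request can be issued from a script. This is a minimal sketch using only the Python standard library. The path and the `x-api-key` header come from this page; the helper names and the 30-second timeout are illustrative assumptions.

```python
import json
import urllib.parse
import urllib.request

PATH = "/gateway-api/v1/compliance/activities"


def build_request(host, api_key, params):
    """Hypothetical helper: build the GET request for one page of events."""
    url = f"https://{host}{PATH}?{urllib.parse.urlencode(params)}"
    # urllib stores the name as "X-api-key"; HTTP header names are case-insensitive.
    return urllib.request.Request(url, headers={"x-api-key": api_key}, method="GET")


def fetch_page(host, api_key, params, timeout=30):
    """Hypothetical helper: send the request and decode the JSON response."""
    request = build_request(host, api_key, params)
    # The timeout value is an assumption; tune it for your network.
    with urllib.request.urlopen(request, timeout=timeout) as response:
        return json.load(response)
```

Read the key from your secret store at run time rather than writing it into the script, since keys never expire.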

### Query parameters

| Parameter | Description |
| - | - |
| `since` or `created_at.gte` | The earliest event time to return, as an RFC 3339 timestamp or epoch seconds. If you build the URL yourself, write a `+` in an offset as `%2B`. Optional. |
| `until` or `created_at.lte` | The latest event time to return, in the same format. Optional. |
| `after_id` | An opaque cursor that continues from where a previous page left off. Pass the `last_id` value from the previous response. |
| `before_id` | An opaque cursor that pages in the other direction. Pass the `first_id` value from the previous response. Cannot be combined with `after_id`. |
| `actor_ids[]` | Return only events performed by the listed actors. Repeat the parameter to pass more than one. |
| `activity_types[]` | Return only events of the listed types. Repeat the parameter to pass more than one. |
| `limit` | Maximum events per page, from 1 to 5000. Defaults to 100. |
| `order` | `desc` returns events newest first, and `asc` returns them oldest first. Defaults to `desc`. Send the same value with every page: `after_id` continues in that order, and `before_id` goes back the other way. |

If you send `actor_ids` or `activity_types` without `[]`, the API ignores the parameter.
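
Two details are easy to get wrong when building the query string: the `[]` suffix on repeated filters and the `%2B` encoding of a `+` in an offset. A minimal sketch that handles both, where `build_query` is a hypothetical helper. It keeps the brackets literal, as this page writes them, because the page does not say whether `%5B%5D` is also accepted.

```python
from urllib.parse import urlencode


def build_query(since, activity_types=(), actor_ids=(), limit=100, order="desc"):
    """Hypothetical helper: encode the query string for one request."""
    pairs = [("since", since), ("limit", limit), ("order", order)]
    # Repeat each filter once per value; without "[]" the API ignores it.
    pairs += [("activity_types[]", value) for value in activity_types]
    pairs += [("actor_ids[]", value) for value in actor_ids]
    # safe="[]" leaves the brackets as is; "+" is still encoded as %2B.
    return urlencode(pairs, safe="[]")


query = build_query(
    "2026-07-01T09:00:00+02:00",
    activity_types=["user.signed_in", "user.role_changed"],
    order="asc",
)
print(query)
# since=2026-07-01T09%3A00%3A00%2B02%3A00&limit=100&order=asc&activity_types[]=user.signed_in&activity_types[]=user.role_changed
```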

The exclusive bounds `created_at.gt` and `created_at.lt` are also accepted if your collector needs them.

The API serves the most recent 30 days of activity. A lower bound earlier than that is treated as 30 days ago.

A URL over 8 KiB or with more than 256 query parameters returns a `414`. When `actor_ids[]` is the only repeated filter, send at most 135 values in a request.
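
To filter on more actors than one request allows, split the list into batches. A minimal sketch, assuming `actor_ids[]` is the only repeated filter; `actor_batch_urls` and its arguments are hypothetical names.

```python
from urllib.parse import urlencode

MAX_ACTORS = 135          # Per-request limit when actor_ids[] is the only repeated filter.
MAX_URL_BYTES = 8 * 1024  # Longer URLs return a 414.


def actor_batch_urls(base_url, actor_ids, since):
    """Hypothetical helper: yield one first-page URL per batch of actor IDs."""
    for start in range(0, len(actor_ids), MAX_ACTORS):
        batch = actor_ids[start:start + MAX_ACTORS]
        pairs = [("since", since)] + [("actor_ids[]", actor) for actor in batch]
        url = base_url + "?" + urlencode(pairs, safe="[]")
        # Fail locally instead of sending a request that would be rejected.
        if len(url.encode("utf-8")) > MAX_URL_BYTES:
            raise ValueError("URL exceeds 8 KiB; use a smaller batch")
        yield url
```

Each batch is a separate query with its own cursors, and adding `after_id` for later pages makes the URL longer than the first-page URL checked here.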

### Response format

The response is a JSON envelope containing a page of events and the cursors for the next and previous pages.

```json theme={null}
{
  "data": [
    {
      "id": "activity_01js0example000000000000",
      "type": "user.signed_in",
      "created_at": "2026-07-01T14:22:09.412Z",
      "organization_id": "org_00000000-0000-0000-0000-000000000000",
      "organization_uuid": "00000000-0000-0000-0000-000000000000",
      "actor": {
        "type": "user_actor",
        "user_id": "usr_00000000-0000-0000-0000-000000000000",
        "email_address": "person@agency.example.com"
      },
      "user_id": "usr_00000000-0000-0000-0000-000000000000",
      "user_email": "person@agency.example.com"
    }
  ],
  "has_more": true,
  "first_id": "<opaque cursor>",
  "last_id": "<opaque cursor>"
}
```

The seconds in `created_at` have up to six decimal places, or no fractional part at all.
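
Because the precision varies, compare parsed timestamps rather than strings: as text, `14:22:09.412Z` sorts before `14:22:09Z` even though it is later. A minimal sketch for Python 3.7 or later, where `parse_created_at` is a hypothetical helper.

```python
from datetime import datetime


def parse_created_at(value):
    """Hypothetical helper: parse created_at with or without fractional seconds."""
    # %f accepts one to six digits; %z accepts "Z" or a numeric offset.
    fmt = "%Y-%m-%dT%H:%M:%S.%f%z" if "." in value else "%Y-%m-%dT%H:%M:%S%z"
    return datetime.strptime(value, fmt)


earlier = parse_created_at("2026-07-01T14:22:09Z")
later = parse_created_at("2026-07-01T14:22:09.412Z")
print(earlier < later)  # True
```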

A key that covers every organization in your tenant also returns events that belong to no single organization, such as changes to tenant-wide settings. On these events, `organization_id` and `organization_uuid` are `null`.

The `actor` object identifies who performed the action. Its `type` is one of:

* `user_actor` for a person acting through the product or admin portal.
* `anthropic_actor` for an action performed by Anthropic personnel or systems on your behalf, such as initial provisioning. No individual identity is included.

Each event also carries fields specific to its type, such as the role a user was changed to or the name of a key that was created.
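
A collector has to allow for actors with no individual identity and for events with no organization. One way to handle both is sketched here; the function names and the `Anthropic` and `tenant-level` labels are illustrative assumptions, not values the API returns.

```python
def describe_actor(event):
    """Hypothetical helper: return a display label for whoever performed the action."""
    actor = event["actor"]
    if actor["type"] == "user_actor":
        return actor["email_address"]
    if actor["type"] == "anthropic_actor":
        return "Anthropic"  # Assumed label; no individual identity is included.
    return actor["type"]    # Defensive fallback for any other actor type.


def describe_scope(event):
    """Hypothetical helper: return the organization ID, or a label when it is null."""
    return event["organization_id"] or "tenant-level"  # Assumed label.
```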

### Identifying users

When one of your own users performs an action, `actor.user_id` and `actor.email_address` name them, including on sign-in events. Actions taken by Anthropic personnel or automated systems appear as `anthropic_actor` with no individual identity, by design.

On every `user.*` activity, two top-level fields identify the user the event is about, so your SIEM can map events back to people in your directory without a separate lookup.

| Field | Description |
| - | - |
| `user_id` | The Claude for Government user ID, in the same `usr_` format as `actor.user_id`. |
| `user_email` | The user's email address at the time of the event. |

The user an event is about is not always the actor. When an administrator changes someone's role, the `actor` block names the administrator and these fields name the user whose role changed.

```json theme={null}
{
  "id": "activity_01js1example000000000000",
  "type": "user.role_changed",
  "created_at": "2026-07-02T09:18:33.205Z",
  "organization_id": "org_00000000-0000-0000-0000-000000000000",
  "organization_uuid": "00000000-0000-0000-0000-000000000000",
  "actor": {
    "type": "user_actor",
    "user_id": "usr_00000000-0000-0000-0000-000000000001",
    "email_address": "tenant-admin@agency.example.com"
  },
  "user_id": "usr_00000000-0000-0000-0000-000000000002",
  "user_email": "person@agency.example.com",
  "old": "owner",
  "new": "primary_owner",
  "by_tenant_admin": true
}
```

On `user.role_changed` and `user.seat_tier_changed` events, `by_tenant_admin: true` means that the change is one an Owner can't make, such as granting the Primary Owner role, and that it was made by a tenant administrator who isn't a [Primary Owner](/docs/government/org-admin/users#understanding-roles) of the organization. Otherwise, the field is absent.
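
Keeping the actor and the affected user in separate fields makes these events easier to search in a SIEM. A minimal sketch for `user.*` events; `summarize_user_event` and its output field names are hypothetical.

```python
def summarize_user_event(event):
    """Hypothetical helper: flatten a user.* event into assumed SIEM field names."""
    # None for anthropic_actor, which carries no individual identity.
    actor_id = event["actor"].get("user_id")
    return {
        "id": event["id"],
        "type": event["type"],
        "actor_id": actor_id,
        "subject_id": event["user_id"],
        "subject_email": event["user_email"],
        "acted_on_self": actor_id == event["user_id"],
        # The field is absent unless it is true, so default to False.
        "by_tenant_admin": event.get("by_tenant_admin", False),
    }
```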

### Activity types

Event types use a dotted `resource.action` naming convention. The categories emitted today include:

* **Users** such as `user.created`, `user.signed_in`, `user.role_changed`, `user.seat_tier_changed`, `user.deactivated`, and `user.reactivated`.
* **Organizations** such as `org.created`, `org.renamed`, and `org.deactivated`.
* **Credentials** such as `api_key.created` and `api_key.revoked`.
* **Seats and tiers** such as `seat_allocation.set`, `seat_allocation.tier_assigned`, `seat_tier.created`, and `seat_tier.updated`.
* **Configuration** such as `org_config.capabilities_set`.
* **Tenant** such as `tenant.sso_configured`, `tenant.admin_added`, and `tenant.config_set`. Only keys created in the tenant admin portal return these types.

New types may be added over time, so a collector should forward unfamiliar types rather than reject them.
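
If you tag events by category, key on the resource part of the type and fall back to a default. In this sketch the mapping is inferred from the example types listed above and may not be complete; `categorize` and the category labels are hypothetical.

```python
# Assumed mapping, inferred from the example types on this page.
CATEGORIES = {
    "user": "users",
    "org": "organizations",
    "api_key": "credentials",
    "seat_allocation": "seats_and_tiers",
    "seat_tier": "seats_and_tiers",
    "org_config": "configuration",
    "tenant": "tenant",
}


def categorize(activity_type):
    """Hypothetical helper: map a resource.action type to a category label."""
    # Match the whole resource name so "org_config" is not mistaken for "org".
    resource = activity_type.partition(".")[0]
    # Unfamiliar types get a label instead of raising, so they are still forwarded.
    return CATEGORIES.get(resource, "uncategorized")
```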

## Connecting to your SIEM

Most deployments run a small scheduled worker that polls the API on a fixed interval, forwards each event to the SIEM's HTTP ingest endpoint, and records a time watermark so the next run picks up where the last one left off. Because the API serves only the most recent 30 days, a worker that falls more than 30 days behind cannot recover the gap.
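
The API treats an older lower bound as 30 days ago rather than rejecting it, so the worker has to notice a gap on its own. A minimal sketch, assuming the worker also stores the time of its last successful run; `missed_window` and `last_success` are hypothetical names.

```python
from datetime import datetime, timedelta, timezone

RETENTION = timedelta(days=30)  # The window the API serves.


def missed_window(last_success, now=None):
    """Hypothetical helper: return the unrecoverable (start, end) range, or None."""
    now = now or datetime.now(timezone.utc)
    earliest_available = now - RETENTION
    if last_success < earliest_available:
        return last_success, earliest_available
    return None
```

The check uses the last successful run rather than the watermark because a quiet organization can have an old watermark without having missed anything.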

A typical run requests `since=<watermark>`, forwards every event returned, and, while `has_more` is true, requests the next page with `after_id=<last_id>`. After all pages are drained, advance your watermark to one hour before the newest `created_at` you saw, because an event can reach the feed after a newer one. That overlap means a run can return events you have already forwarded, so your collector should deduplicate on `id`. Event `id` values are stable and unique, which makes it safe to retry a page or use an overlapping `since` without creating duplicate records in the SIEM.
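
One run of that loop can be sketched as follows. The callables `fetch_page` (takes query parameters, returns the decoded response) and `forward` (sends one event to the SIEM) are hypothetical and supplied by you. Resending `since` and `limit` with each cursor, and never moving the watermark backward, are assumptions of this sketch.

```python
from datetime import datetime, timedelta

OVERLAP = timedelta(hours=1)  # Covers events that reach the feed late.


def parse_time(value):
    """Parse created_at with or without fractional seconds."""
    fmt = "%Y-%m-%dT%H:%M:%S.%f%z" if "." in value else "%Y-%m-%dT%H:%M:%S%z"
    return datetime.strptime(value, fmt)


def run_once(fetch_page, forward, watermark, seen_ids):
    """Hypothetical worker: drain all pages and return the next watermark."""
    # Epoch seconds avoid having to encode a "+" offset.
    params = {"since": int(watermark.timestamp()), "order": "asc", "limit": 500}
    newest = None
    while True:
        page = fetch_page(params)
        for event in page["data"]:
            created = parse_time(event["created_at"])
            newest = created if newest is None else max(newest, created)
            if event["id"] not in seen_ids:
                forward(event)
                seen_ids.add(event["id"])  # Record only after a successful send.
        if not page["has_more"]:
            break
        # Keep the same order; resending the other parameters is an assumption.
        params = {**params, "after_id": page["last_id"]}
    if newest is None:
        return watermark  # Nothing returned, so keep the current watermark.
    return max(watermark, newest - OVERLAP)
```

Persist both the returned watermark and `seen_ids` between runs. IDs of events older than the watermark can be pruned, since later runs no longer request them.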

## When the API is disabled

Your tenant administrator can turn off the **Compliance API** setting on the [tenant Config page](/docs/government/tenant-admin/configuration). When that setting is off, nobody can create a key for this API in the organization or tenant admin portal. Every call to `/gateway-api/v1/compliance/activities` returns a `400`, including calls made with keys that were valid before the setting changed.

Listing and revoking existing keys in either portal remains available even when the setting is off, so an exposed key can still be revoked.
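
A collector should raise an alert and leave its watermark alone when calls start failing. A minimal sketch, assuming the worker uses `urllib`; `guarded_run`, `run`, `alert`, and the hint text are hypothetical. This page does not say whether other problems also return a `400`, so the hint names the setting as a possible cause only.

```python
from urllib.error import HTTPError

# Assumed hint text for the two status codes described on this page.
HINTS = {
    400: "HTTP 400: check whether the Compliance API setting is turned off",
    414: "HTTP 414: URL too long or too many query parameters",
}


def guarded_run(run, watermark, alert):
    """Hypothetical wrapper: run one poll and keep the watermark on an HTTP error."""
    try:
        return run(watermark)  # run returns the next watermark on success.
    except HTTPError as error:
        alert(HINTS.get(error.code, f"HTTP {error.code}"))
        return watermark  # Unchanged, so the next run retries the same window.
```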

## Things to know

* The Claude for Government Compliance API is served from the Claude for Government service hostname, not from `api.anthropic.com`. Use the same host you use to reach the admin portal.
* There is no separate Splunk add-on. The polling pattern described under [Connecting to your SIEM](#connecting-to-your-siem) is the reference implementation for a Splunk HTTP Event Collector job.
* The OpenTelemetry export from the Claude applications is a separate log stream, configured with **Telemetry endpoint** on the [Config](/docs/government/config/settings#telemetry-endpoint) page. It carries per-session tool and telemetry events to a collector you specify, while this API carries administrative audit events.
* The Compliance API returns governance and audit events only. It does not return conversation content, files, or anything your users type into Claude.
* Keys created in the tenant admin portal have their own limit of 50 active keys, regardless of what each key can read. This limit is separate from each organization's [limit](/docs/government/org-admin/admin-api-keys#create-a-key).
* `first_id` and `last_id` are opaque cursors. Pass them back exactly as received rather than constructing them yourself.
* If your network enforces a [tenant restriction](/docs/government/tenant-admin/tenant-restrictions), the same restriction applies to Compliance API requests.
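
For the Splunk HTTP Event Collector job mentioned above, the forwarding step might look like this sketch. It assumes Splunk's JSON event endpoint (typically `/services/collector/event`) and its `Authorization: Splunk <token>` header; `build_hec_request` and the `claude:compliance` source type are hypothetical names.

```python
import json
import urllib.request
from datetime import datetime


def build_hec_request(hec_url, token, events):
    """Hypothetical helper: batch Compliance API events into one HEC request."""
    records = []
    for event in events:
        value = event["created_at"]
        fmt = "%Y-%m-%dT%H:%M:%S.%f%z" if "." in value else "%Y-%m-%dT%H:%M:%S%z"
        records.append(json.dumps({
            # Index by when the event happened, as epoch seconds.
            "time": datetime.strptime(value, fmt).timestamp(),
            "sourcetype": "claude:compliance",  # Assumed name; choose your own.
            "event": event,
        }))
    # HEC accepts several JSON objects one after another in a single body.
    body = "\n".join(records).encode("utf-8")
    headers = {"Authorization": f"Splunk {token}", "Content-Type": "application/json"}
    return urllib.request.Request(hec_url, data=body, headers=headers, method="POST")
```

Send the result with `urllib.request.urlopen`, and mark the events as forwarded only after the request succeeds.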