# Config at the organization level
Source: https://claude.com/docs/government/org-admin/configuration

Set product settings for everyone in your organization on the Config page, and see how connectors and plugins inherited from your tenant behave there.

> **Who this is for:** Organization owners who set product behavior for everyone in their organization.

In the organization view of the admin portal, go to **Settings > Config**. The Config page works the same way at the tenant and organization levels, with the same list of settings. See [How Config works](/docs/government/config/overview) for how levels, locks, and groups combine, and [Available settings](/docs/government/config/settings) for what each setting does.

A setting marked **Locked by your tenant** can be changed only by a tenant administrator; see [Locks](/docs/government/config/overview#locks).

Connectors and plugins the tenant has added are labeled **Inherited from your tenant** and cannot be changed from the organization view. If you add a connector or plugin with the same name as an inherited one, yours takes priority for your members. See [Change or stop an inherited connector](/docs/government/connectors/overview#change-or-stop-an-inherited-connector) and [Where plugins are added](/docs/government/config/plugins-and-connectors#where-plugins-are-added).
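
The same-name priority rule can be modeled as a merge in which organization entries replace inherited ones. This is a minimal sketch, not the product's implementation or API. The `Connector` class, the `effective_connectors` function, and the `wiki` and `tickets` names are hypothetical.

```python
from dataclasses import dataclass


# Hypothetical model for illustration only; not a product API or schema.
@dataclass(frozen=True)
class Connector:
    name: str
    added_by: str  # "tenant" or "organization"


def effective_connectors(
    tenant: list[Connector], org: list[Connector]
) -> dict[str, Connector]:
    """Return the connectors that apply to members, keyed by name."""
    # Start with everything inherited from the tenant.
    result = {c.name: c for c in tenant}
    # An organization connector with the same name replaces the inherited one.
    result.update({c.name: c for c in org})
    return result


# Hypothetical connector names.
tenant = [Connector("wiki", "tenant"), Connector("tickets", "tenant")]
org = [Connector("wiki", "organization")]

effective = effective_connectors(tenant, org)
for name, connector in effective.items():
    print(name, connector.added_by)
# wiki organization
# tickets tenant
```

In this sketch the tenant's `wiki` entry is never modified: the organization's entry only takes its place for that organization's members, while `tickets` stays inherited.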