# Organization administration
Source: https://claude.com/docs/government/org-admin/overview

Manage the people, seats, and settings for a single organization within your agency: users, roles, seat tiers, usage, billing, and Config.

> **Who this portal is for:** Organization owners. If you manage multiple organizations across your agency, see the [Tenant administration](/docs/government/tenant-admin/overview) guide instead.

The organization admin portal is where you manage the people, seats, and settings for a single organization in Claude for Government.

Video: Organization owners: users, seat tiers, and Readiness (1 min 48 s). Narrated by an AI-generated voice, with on-screen captions.

[Transcript](/docs/government/video-walkthroughs#users-seat-tiers-and-readiness-for-organization-owners)

## Key concepts

In an organization, a member's [role](/docs/government/org-admin/users#understanding-roles) determines what they can manage, and their [seat tier](/docs/government/org-admin/seat-tiers) determines which models they can use and how much they can use them. To learn how organizations fit into your agency's tenant, see [How your deployment is organized](/docs/government/overview#how-your-deployment-is-organized).
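
The following is a minimal sketch of that split, modeling role and seat tier as two separate attributes of a member. Only the role names come from this page. The classes, functions, tier name, model names, and spend limit are hypothetical and do not represent a Claude for Government API.

```python
from dataclasses import dataclass, replace
from enum import Enum


class Role(Enum):
    """Organization roles named on this page."""
    USER = "User"
    OWNER = "Owner"
    PRIMARY_OWNER = "Primary Owner"


@dataclass(frozen=True)
class SeatTier:
    """Hypothetical tier: which models a member can use, and how much."""
    name: str
    models: frozenset[str]
    spend_limit: int  # Assumption: a single number in arbitrary units.


@dataclass(frozen=True)
class Member:
    """Hypothetical member record with role and tier stored separately."""
    role: Role
    tier: SeatTier


def can_manage_org(member: Member) -> bool:
    # Looks only at the role.
    return member.role in {Role.OWNER, Role.PRIMARY_OWNER}


def can_use_model(member: Member, model: str) -> bool:
    # Looks only at the seat tier.
    return model in member.tier.models


# Placeholder tier and model names, for illustration only.
basic = SeatTier("basic", frozenset({"model-a"}), spend_limit=100)
member = Member(Role.USER, basic)

# In this sketch, changing the role leaves model access unchanged.
promoted = replace(member, role=Role.OWNER)
```

In this model, `promoted` can manage the organization but still has access only to `model-a`, because its tier did not change.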

## Who can access it

You can reach the organization admin portal if your role in the organization is **Owner** or **Primary Owner**. Users who hold the standard **User** role are redirected to their personal account page instead.

> **For tenant administrators:** You can also open this portal for any organization in your tenant. When the tenant has more than one organization, an organization switcher appears at the top of the admin view so you can choose which one to manage. Changes you make apply to the organization you are managing, and the audit trail records your own identity as the actor.
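
The access rules above can be sketched as three small checks. This is an illustration under stated assumptions, not the portal's implementation: all function names, field names, return values, and sample identities are hypothetical, and it assumes tenant administrator access applies regardless of the person's role in the organization.

```python
from dataclasses import dataclass

ADMIN_ROLES = frozenset({"Owner", "Primary Owner"})


@dataclass(frozen=True)
class Visitor:
    """Hypothetical view of the signed-in person."""
    email: str
    org_role: str
    is_tenant_admin: bool = False


def landing_page(visitor: Visitor) -> str:
    # Assumption: tenant admin access is granted whatever the org role is.
    if visitor.is_tenant_admin or visitor.org_role in ADMIN_ROLES:
        return "org-admin-portal"
    return "personal-account"  # Standard users are redirected here.


def shows_org_switcher(visitor: Visitor, org_count: int) -> bool:
    # Shown to tenant admins when the tenant has more than one organization.
    return visitor.is_tenant_admin and org_count > 1


def audit_entry(visitor: Visitor, org_id: str, action: str) -> dict[str, str]:
    # The change targets the selected organization; the actor is the visitor.
    return {"actor": visitor.email, "organization": org_id, "action": action}


tenant_admin = Visitor("admin@example.com", "User", is_tenant_admin=True)
entry = audit_entry(tenant_admin, "org-b", "change-seat-tier")
```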

## Getting around

To open the [user view](/docs/government/account/overview), select **Switch to user view** in the page footer. If you are also a tenant administrator, the footer includes a **Switch to tenant view** link as well.
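
As a minimal sketch, the view-switching links in the footer depend on one condition. The link labels come from this page; the function name is a placeholder.

```python
def footer_switch_links(is_tenant_admin: bool) -> set[str]:
    """Hypothetical helper: view-switching links shown in the portal footer."""
    links = {"Switch to user view"}  # Offered to everyone in the portal.
    if is_tenant_admin:
        links.add("Switch to tenant view")
    return links
```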

## Pages in this portal

* **[Setup wizard](/docs/government/org-admin/setup-wizard)**: finish setting up a new organization
* **[Users](/docs/government/org-admin/users)**: find users, change their role or seat tier, and check their usage
* **[Seats](/docs/government/org-admin/seats)**: see how many seats of each tier your organization has and how many are currently in use
* **[Tiers](/docs/government/org-admin/seat-tiers)**: review the Anthropic-managed seat tiers and create your own tiers with custom model access and spend limits
* **[Group mappings](/docs/government/org-admin/provisioning)**: map directory groups to seat tiers and roles so that users added through your directory land in the right place automatically
* **[Analytics](/docs/government/org-admin/analytics)**: review requests, tokens, and top users over time across your organization
* **[Billing](/docs/government/org-admin/billing)**: see the billing account that funds your organization and any spend caps
* **[Readiness](/docs/government/org-admin/readiness)**: see what is blocking users from using Claude and where each item is resolved
* **[Config](/docs/government/org-admin/configuration)**: adjust product settings, such as which products members get, for everyone in your organization
* **[Admin API keys](/docs/government/org-admin/admin-api-keys)**: create and manage the read-only keys your tools use with the [Compliance API](/docs/government/org-admin/compliance-api) and the [Analytics API](/docs/government/org-admin/analytics-api)

The **Billing** and **Group mappings** tabs appear in the navigation only when they apply to your organization. The documentation for each page explains when its tab appears.

> [!NOTE]
>
> Single sign-on and the System for Cross-domain Identity Management (SCIM) provisioning connection are configured at the tenant level, so they are managed on the [tenant portal's Identity and access page](/docs/government/tenant-admin/identity-and-access) rather than here. Tenant administrators also manage the routing rules that place people in your organization there.

## How changes take effect

Most changes you make in this portal take effect immediately. A seat tier change, a spend limit update, or a rate limit reset applies to the affected user's very next request. To learn when settings on the **Config** page reach your users' Claude applications, see [When changes take effect](/docs/government/config/overview#when-changes-take-effect).
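
One way to picture this behavior is a check that reads the user's current settings on every request. The sketch below assumes a simple in-memory model with a plain request counter standing in for rate limits. The class, tier names, model names, and numbers are hypothetical, and it does not describe how the service is built.

```python
from dataclasses import dataclass

# Hypothetical tiers mapped to the models they allow.
TIER_MODELS = {"basic": {"model-a"}, "advanced": {"model-a", "model-b"}}


@dataclass
class UserState:
    """Hypothetical per-user settings and usage."""
    tier: str
    spend_limit: int
    request_cap: int  # Assumption: a fixed count stands in for rate limits.
    spent: int = 0
    requests_used: int = 0


def handle_request(user: UserState, model: str, cost: int) -> bool:
    """Check the current settings, and record usage if the request is allowed."""
    if model not in TIER_MODELS[user.tier]:
        return False
    if user.spent + cost > user.spend_limit:
        return False
    if user.requests_used >= user.request_cap:
        return False
    user.spent += cost
    user.requests_used += 1
    return True


user = UserState(tier="basic", spend_limit=10, request_cap=1)
before_tier_change = handle_request(user, "model-b", cost=1)  # False

user.tier = "advanced"  # An owner changes the seat tier.
after_tier_change = handle_request(user, "model-b", cost=1)  # True

at_cap = handle_request(user, "model-b", cost=1)  # False
user.requests_used = 0  # An owner resets the user's rate limits.
after_reset = handle_request(user, "model-b", cost=1)  # True
```

Because nothing in this sketch is cached between requests, each change is visible to the call that follows it.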