# Group mappings
Source: https://claude.com/docs/government/org-admin/provisioning

Map directory groups to seat tiers and roles in your organization, and see how mappings are applied and what a deactivation in your directory does.

> **Who this is for:** Organization owners who want directory groups to drive seat tiers and roles automatically.

Once a SCIM connection is in place, your directory groups appear on the **Group mappings** tab. You can map each group to a **seat tier** (a named level of access that determines which Claude models and usage limits a user gets) and a **role** (which controls whether a user can access this admin portal).

You can choose from all the groups synced to your tenant, but the mappings you add apply only to your organization's members.

> [!NOTE]
>
> The **Group mappings** tab appears in the navigation only if automatic directory provisioning has been set up for your tenant. If you don't see the tab, your tenant administrator has not connected a directory. These related settings are covered on other pages:
>
> * **SCIM connection**: the base URL and secret token are set up once for the whole tenant under [SCIM provisioning](/docs/government/tenant-admin/identity-and-access#scim-provisioning) on the tenant portal's Identity and access page.
> * **Group to organization routing**: mapping directory groups to organizations is handled under [Provisioning rules](/docs/government/tenant-admin/identity-and-access#provisioning-rules-scim) on the same page.

## Group to seat tier

To add a mapping, choose a group and a tier and click **Add**. Members of the group, including existing users, are moved to that tier. Each group can be mapped to at most one tier, so to change a group's tier, click **Remove** on its mapping and add a new one.

* **Someone who leaves a mapped group, or whose group's mapping is removed,** keeps the tier, with its models and spend limits, until another mapping or an owner moves them. If the tier has a seat limit, a [reconciliation](#how-mappings-are-applied) can also move them.
* **Mapping a group to a tier with a seat limit** can move other people off that tier. At a reconciliation, provisioned users on the tier who are in no mapped group can be moved to the tier described in [step 3](/docs/government/org-admin/seats#how-seats-are-assigned-automatically) of automatic seat assignment, if that tier comes before their current one. Users on the tier marked **New members start here** stay where they are.
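
The rules above can be sketched as a small model that shows when a provisioned user with no mapped group may be moved off their tier. This is a minimal sketch, not the product's implementation: the `Tier` class, both functions, the group and tier names, and the numeric `position` used for "comes before" are all hypothetical, and the step 3 tier is passed in rather than computed.

```python
# Illustrative model only: every name below is hypothetical, not a product API.
from dataclasses import dataclass


@dataclass(frozen=True)
class Tier:
    name: str
    position: int  # In this sketch, a lower number means the tier "comes before".
    has_seat_limit: bool
    new_members_start_here: bool = False


def add_mapping(mappings: dict, group: str, tier: Tier) -> None:
    """Map a group to a tier. A group can have at most one tier."""
    if group in mappings:
        raise ValueError(f"remove the existing mapping for {group} first")
    mappings[group] = tier


def may_be_moved(groups: set, current: Tier, step3_tier: Tier, mappings: dict) -> bool:
    """Return True if a provisioned user could be moved to the step 3 tier."""
    if any(group in mappings for group in groups):
        return False  # The user's own mapping decides their tier instead.
    if not current.has_seat_limit or current.new_members_start_here:
        return False  # No seat limit, or the marked tier: the user stays.
    return step3_tier.position < current.position


basic = Tier("Basic", position=1, has_seat_limit=True)
advanced = Tier("Advanced", position=2, has_seat_limit=True)

mappings = {}
add_mapping(mappings, "analysts", advanced)

print(may_be_moved({"interns"}, advanced, basic, mappings))   # True
print(may_be_moved({"analysts"}, advanced, basic, mappings))  # False
```

A result of `True` means a move is possible at a reconciliation, not that it is certain.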

If no groups have appeared at all, ask your tenant administrator to assign groups to the Claude for Government application in your identity provider and run a provisioning sync first.

## Group to role

For your first role mapping, map a group that contains all your Owners to **Owner**. An Owner left out of that group can lose access to this portal. You cannot map a group to Primary Owner; grant that role on the [Users](/docs/government/org-admin/users) page.

While this organization has no group-to-role mapping, members keep their roles unless a rule [moves them to another organization](/docs/government/tenant-admin/identity-and-access#when-rules-move-people). Once it has at least one, every member [linked to your directory](/docs/government/tenant-admin/identity-and-access#existing-accounts-when-you-connect-scim), except a Primary Owner, gets their mapped role, or **User** if none of their groups is mapped. You therefore don't need to map any group to **User**.
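
A minimal sketch of this role logic shows why the first mapping matters for Owners. The function name, its parameters, and the group names are hypothetical. It ignores moves between organizations, covers only members linked to your directory, and returns a set of possible roles because you can't see which mapping wins when several apply.

```python
# Illustrative model only: names and parameters are hypothetical, not a product API.
def possible_roles(current_role: str, groups: set, role_mappings: dict) -> set:
    """Return the roles a linked member could hold after a reconciliation."""
    if not role_mappings:
        return {current_role}  # No role mappings yet: roles are kept.
    if current_role == "Primary Owner":
        return {current_role}  # Mappings never change a Primary Owner.
    mapped = {role_mappings[group] for group in groups if group in role_mappings}
    return mapped or {"User"}  # No mapped group: fall back to User.


role_mappings = {"org-owners": "Owner"}

# An Owner in the mapped group keeps the role.
print(possible_roles("Owner", {"org-owners"}, role_mappings))  # {'Owner'}
# An Owner left out of the mapped group falls back to User.
print(possible_roles("Owner", {"finance"}, role_mappings))     # {'User'}
```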

## How mappings are applied

A reconciliation pass applies each push from your identity provider to your user list.

* **After a mapping change.** Adding or removing a mapping starts a full reconciliation, so existing users are re-evaluated without waiting for your identity provider's next sync. In a very large directory, a full reconciliation can take hours.
* **Several mapped groups.** When a provisioned user belongs to several groups mapped to a seat tier, the group highest in your tenant's [group priority](/docs/government/tenant-admin/identity-and-access#directory-groups) decides the tier. For roles, the decision follows an order you can't see or change, and **User** can win over **Owner**. For that reason, don't map a group that includes your Owners, such as an all-staff group, to **User**.
* **No mapped group.** See [How seats are assigned automatically](/docs/government/org-admin/seats#how-seats-are-assigned-automatically).
* **No free seats.** If a new person's mapped or marked tier is full, provisioning doesn't add them yet. An existing member whose mapped tier is full keeps their current tier or stays **Unassigned**. Provisioning tries again at each full reconciliation (changing seat allocations or mappings starts one) and when your directory updates their entry.
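
The tier cases above can be sketched for one provisioned person who is in at least one mapped group. This is a minimal sketch under stated assumptions: the function, its parameters, and the group and tier names are hypothetical, `priority` lists groups from highest to lowest, and a member already on their mapped tier is assumed to need no extra seat. The case with no mapped group is left out because it follows the automatic seat assignment rules.

```python
# Illustrative model only: names and parameters are hypothetical, not a product API.
from typing import Optional


def place(groups: set, current_tier: Optional[str], tier_mappings: dict,
          priority: list, free_seats: dict) -> Optional[str]:
    """Return the resulting tier, or None if a new person is not added yet.

    current_tier is None for a new person and may be "Unassigned" for a member.
    """
    # Keep the person's mapped groups, ordered from highest to lowest priority.
    ranked = [g for g in priority if g in groups and g in tier_mappings]
    if not ranked:
        raise ValueError("no mapped group: not covered by this sketch")
    target = tier_mappings[ranked[0]]
    if target == current_tier:
        return target  # Assumption: staying on the same tier needs no new seat.
    if free_seats.get(target, 0) > 0:
        return target
    # The tier is full: a member stays put, and a new person (None) waits.
    return current_tier


tier_mappings = {"research": "Advanced", "all-staff": "Basic"}
priority = ["research", "all-staff"]
both = {"research", "all-staff"}

print(place(both, "Basic", tier_mappings, priority, {"Advanced": 1}))  # Advanced
print(place(both, "Basic", tier_mappings, priority, {"Advanced": 0}))  # Basic
print(place(both, None, tier_mappings, priority, {"Advanced": 0}))     # None
```

Only the highest-priority mapped group is considered in this sketch, so a full tier does not fall through to the tier of a lower-priority group.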

## What your directory controls

* Provisioning is the source of truth while it is connected. A seat tier (including **Unassigned**) or role you set manually on the [Users](/docs/government/org-admin/users) page can be overwritten at the next reconciliation. Make permanent changes in your directory or in your group mappings instead.
* Deactivating a user in your directory deactivates their linked account in Claude for Government and releases its seat, unless provisioning refuses the deactivation. Reactivating them in the directory reactivates them here if a seat is free for them. If they stay deactivated here, free a seat for them, then deactivate and reactivate them again in your directory.
* Provisioning will not deactivate or demote a Primary Owner, and it will not deactivate your tenant's only active tenant administrator. To deactivate a Primary Owner, first change their role on the [Users](/docs/government/org-admin/users) page (if they are the only one, make someone else Primary Owner first), then have your directory send or resend the deactivation.
* Provisioning can also refuse to deactivate a user whose account is not yet linked to your directory: see [Existing accounts when you connect SCIM](/docs/government/tenant-admin/identity-and-access#existing-accounts-when-you-connect-scim).
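
The deactivation and reactivation rules above can be sketched as two checks. This is a minimal sketch, not the product's implementation: the `Account` class, both functions, and the outcome strings are hypothetical, and an unlinked account is reported as "may be refused" because that outcome depends on rules covered on the linked page.

```python
# Illustrative model only: every name and string below is hypothetical.
from dataclasses import dataclass


@dataclass
class Account:
    role: str
    linked: bool = True
    is_active_tenant_admin: bool = False


def on_directory_deactivate(account: Account, active_tenant_admins: int) -> str:
    """Describe what a deactivation sent by the directory does to an account."""
    if account.role == "Primary Owner":
        return "refused"  # Change their role first, then resend.
    if account.is_active_tenant_admin and active_tenant_admins == 1:
        return "refused"  # The tenant's only active tenant administrator.
    if not account.linked:
        return "may be refused"  # Not yet linked to the directory.
    return "deactivated, seat released"


def on_directory_reactivate(free_seats: int) -> str:
    """Describe what a reactivation does, given the seats free for the user."""
    return "reactivated" if free_seats > 0 else "stays deactivated"


print(on_directory_deactivate(Account("User"), 2))           # deactivated, seat released
print(on_directory_deactivate(Account("Primary Owner"), 2))  # refused
print(on_directory_reactivate(0))                            # stays deactivated
```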