# Readiness
Source: https://claude.com/docs/government/org-admin/readiness

Readiness checks for your organization: what the checks on credits, spend caps, seats, seat tiers, models, and products mean, and who can clear each one.

> **Who this is for:** Organization owners who are setting up an organization for the first time, or who need to find out why their users are unable to use Claude.

The **Readiness** page shows what this organization still needs before its members can use Claude, and where each item is resolved. To open it, go to **Settings > Readiness** in the organization admin portal. You normally work through it once when the organization is first set up, then return whenever the **Settings** menu shows a notification dot, which means a required step is unfinished.

The first unfinished required step explains why it is blocked. It then either offers a button that takes you to the page where you make the fix, or names who it is waiting on, such as **Waiting on Anthropic** or **Waiting on your tenant admin**. Any other unfinished steps appear under **Also review**, each with its reason. If members can't use Claude, review those steps too.
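The way the page sorts its steps can be sketched as a small Python model. This is a minimal illustration of the behavior described here, not the portal's actual code or API. The `Step` class, its fields, and the `summarize` function are hypothetical names, and the sample marks every step as required purely for illustration.

```python
from dataclasses import dataclass
from typing import List, Optional, Tuple


@dataclass
class Step:
    """Hypothetical model of one readiness step; field names are illustrative."""
    name: str
    required: bool
    finished: bool
    # Who the step is waiting on; None is assumed to mean a fix button is offered.
    waiting_on: Optional[str] = None


def summarize(steps: List[Step]) -> Tuple[bool, Optional[Step], List[Step]]:
    """Return (show_dot, first unfinished required step, "Also review" steps)."""
    unfinished = [s for s in steps if not s.finished]
    # The highlighted step is the first unfinished step that is required.
    first = next((s for s in unfinished if s.required), None)
    # Every other unfinished step goes under "Also review".
    also_review = [s for s in unfinished if s is not first]
    # The dot appears only when some required step is unfinished.
    return first is not None, first, also_review


# Sample data: the required flags here are an assumption for the example.
steps = [
    Step("Activate the organization", required=True, finished=True),
    Step("Add credits", required=True, finished=False, waiting_on="Anthropic"),
    Step("Enable a product", required=True, finished=False),
]

show_dot, first, also_review = summarize(steps)
print(show_dot)                        # True
print(first.name)                      # Add credits
print([s.name for s in also_review])   # ['Enable a product']
```

In this sketch, a required step can land under **Also review** simply because another required step comes before it, which is why those steps are worth checking as well.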

Your tenant administrator can clear the steps marked **Waiting on your tenant admin** from the [tenant Readiness page](/docs/government/tenant-admin/readiness), which shows every organization's checklist in one place.

## What the checks mean

The table shows what each check means when it is unfinished, and who can clear it.

| Check | What it means | Who clears it |
| - | - | - |
| **Activate the organization** | This organization has been deactivated. While it is inactive, its members cannot sign in and none of the other checks can be cleared. | Anthropic |
| **Assign a seat tier to the organization** | No seat tier is available to this organization. Until one is, no member can be given a seat. | You, or whoever the step names |
| **Add credits** | The billing account your organization draws from needs credits. Until it has them, every message from a user on a [self-managed tier](/docs/government/org-admin/seat-tiers#anthropic-managed-versus-self-managed-tiers) is refused. | Only Anthropic can add credits |
| **Raise the organization's spend cap** | A tenant administrator has set a spend cap on your organization that is too low to cover a request. Every request from a user on a self-managed tier is refused until the cap is raised or cleared. | Only a tenant administrator can change caps |
| **Assign a model to your seat tier** | No seat tier in this organization both allows a usable model and has usage limits high enough for one request, so nobody can send a message regardless of credits or seats. | You, on the [Seat tiers](/docs/government/org-admin/seat-tiers) page, by adding a model or raising the tier's limits. Anthropic, for a tier you can't edit |
| **Allocate seats** | New members arrive without a seat and cannot send messages. | Your tenant administrator, or the organization that manages your billing account: see [Seats](/docs/government/org-admin/seats) |
| **Assign seat tiers to members** | An active member has no seat tier, and a member without one cannot use Claude. | You, on the [Users](/docs/government/org-admin/users) page, when a seat is free. A member without a seat shows **Unassigned** there. See also [How seats are assigned automatically](/docs/government/org-admin/seats#how-seats-are-assigned-automatically) |
| **Enable a product** | No Claude product, such as Claude Desktop, Claude Code, or Claude for Microsoft 365, is enabled for this organization. With nothing enabled, no client application can start. | You or your tenant administrator, on the [Config](/docs/government/org-admin/configuration) page |
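To see how the checks combine when one member can't use Claude, the table can be sketched as a small troubleshooting function. This is a minimal model, not the product's logic or API. The `Org` class, its fields, the tier strings, and `blockers` are hypothetical names. The sketch applies credits and spend caps to self-managed tiers, which are the tiers the table names for those checks.

```python
from dataclasses import dataclass
from typing import List, Optional


@dataclass
class Org:
    """Hypothetical snapshot of an organization; field names are illustrative."""
    active: bool = True
    has_seat_tier: bool = True
    has_credits: bool = True
    cap_covers_request: bool = True
    has_usable_model: bool = True  # some tier allows a model and one request
    seats_allocated: bool = True
    has_product: bool = True


def blockers(org: Org, member_tier: Optional[str]) -> List[str]:
    """List the checks that could stop one member; None means Unassigned."""
    # While the organization is inactive, no other check can be cleared.
    if not org.active:
        return ["Activate the organization"]

    found = []
    if member_tier is None:
        # A member without a seat tier cannot use Claude.
        if not org.has_seat_tier:
            found.append("Assign a seat tier to the organization")
        if not org.seats_allocated:
            found.append("Allocate seats")
        found.append("Assign seat tiers to members")
    elif member_tier == "self-managed":
        # The table names self-managed tiers for these two checks.
        if not org.has_credits:
            found.append("Add credits")
        if not org.cap_covers_request:
            found.append("Raise the organization's spend cap")

    # These two checks affect every member, whatever their tier.
    if not org.has_usable_model:
        found.append("Assign a model to your seat tier")
    if not org.has_product:
        found.append("Enable a product")
    return found


org = Org(has_credits=False)
print(blockers(org, "self-managed"))       # ['Add credits']
print(blockers(org, None))                 # ['Assign seat tiers to members']
```

In this sketch, two members of the same organization can be blocked by different checks, so it helps to confirm a member's seat tier before looking at credits or caps.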