# Seat tiers
Source: https://claude.com/docs/government/org-admin/seat-tiers

Seat tiers set which Claude models a user can access and how much they can spend. Organization owners create and manage their own seat tiers.

> **Who this is for:** Organization owners who need to review the seat tiers available to their organization or define their own.

A **seat tier** defines which Claude models a user may access and how much they may spend in a given period. Every user is on exactly one tier or is unassigned.

The **Tiers** page lists the tiers available to your organization. A switch below the list also shows the tiers that your organization has no seats on. To open the page, go to **People > Tiers** in the [organization admin portal](/docs/government/org-admin/overview#who-can-access-it). Tenant administrators reach that portal through **Switch to org view** in the tenant view's footer.

> [!NOTE]
>
> These tasks are covered on other pages:
>
> * **Put a user on a tier**: see [Assigning a seat tier](/docs/government/org-admin/users#assigning-a-seat-tier)
> * **Turn a Claude product on or off**: see [Product availability](/docs/government/config/settings#product-availability)

The tiers your organization creates are **self-managed tiers**, and only your organization can use them. They draw from the credits in the [billing account](/docs/government/org-admin/billing) your organization spends from. Requests from people on these tiers are therefore refused while that account has no credits or while your organization is at a spend cap. Self-managed tiers have no seat limit unless one is set.

> [!NOTE]
>
> **Anthropic-managed tiers.** If your agency buys seats, Anthropic sets up your tiers, and you don't need to create any. You can't delete an Anthropic-managed tier or change what it allows, and its spend limits aren't shown. To start new members on one, go to **People > Tiers**, open the tier, select [**New members start here**](/docs/government/org-admin/seats#how-seats-are-assigned-automatically), and click **Save**. These tiers don't draw from credits, so people on them keep working while the account has none.
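
The difference in how the two kinds of tier depend on billing can be sketched in a few lines. This is a minimal illustration, not the service's code: `Billing`, its fields, and `billing_allows_request` are hypothetical names. It also assumes that the organization's spend cap doesn't block Anthropic-managed tiers, which this page doesn't state.

```python
from dataclasses import dataclass


@dataclass
class Billing:
    """Hypothetical snapshot of an organization's billing state."""
    credits: float           # credits left in the billing account
    spend_cap_reached: bool  # True once the organization has reached a spend cap


def billing_allows_request(self_managed: bool, billing: Billing) -> bool:
    """Hypothetical check: does billing state let a request through?"""
    if not self_managed:
        # Anthropic-managed tiers don't draw from credits.
        # Assumption: the spend cap doesn't block them either.
        return True
    # Self-managed tiers need credits and room under the spend cap.
    return billing.credits > 0 and not billing.spend_cap_reached


empty = Billing(credits=0, spend_cap_reached=False)
print(billing_allows_request(True, empty))   # False
print(billing_allows_request(False, empty))  # True
```

This covers the billing condition only. A tier's own spend limits and allowed models are separate checks.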

## Creating a self-managed tier

You can create, edit, and delete self-managed tiers only if your tenant has [allowed organizations to manage their own seat tiers](/docs/government/config/settings#let-organizations-manage-their-own-seat-tiers). Go to **People > Tiers**, click **New seat tier**, and fill in the form. If you don't see the button, ask a tenant administrator to turn on that setting. If the setting is already on and the button is still missing, contact your Anthropic representative.

> [!WARNING]
>
> Make sure your [billing account](/docs/government/org-admin/billing) has credits before anyone is placed on the tier, or their requests are refused.

The form includes these settings:

* **Five-hour spend limit** sets how much, in dollars, each user on this tier can spend in a 5-hour window. When a user reaches this amount, further requests are refused until the limit [resets](/docs/government/account/usage#reading-the-reset-times).
* **Seven-day spend limit** does the same for a 7-day window. Both limits apply at the same time, so whichever is reached first stops the user.
* **Allowed models** controls which [Claude models](/docs/government/desktop/models) users on this tier may use. If you leave it empty, users on the tier have no model access. Claude Desktop's model picker leaves out models marked **Deprecated**, so allow at least one model that isn't deprecated.
* **Default model** sets the model that new chats, tasks, and Code sessions in Claude Desktop start on, chosen from the tier's allowed models. It applies to users who haven't picked a model or effort level in the model picker.
* **Always start with the default model** starts every new chat, task, and Code session on the default model. It requires a **Default model** and Claude Desktop 2.110.0 or later.
* **New members start here** makes this the tier that people start on when they join your organization, as described under [How seats are assigned automatically](/docs/government/org-admin/seats#how-seats-are-assigned-automatically). Turning it on here turns it off for any other tier. On a tier with a seat limit and a mapped group, turning it off can move provisioned users who are in no mapped group [to another tier](/docs/government/org-admin/provisioning#group-to-seat-tier).
* **Sort order** sets this tier's position in the order in which tiers with a seat limit take new members, lowest number first. See [How seats are assigned automatically](/docs/government/org-admin/seats#how-seats-are-assigned-automatically).
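
To show how the spend limits and model settings combine, here is a minimal sketch of the rules above. The class, function, and model names (`SeatTier`, `request_allowed`, `starting_model`, `model-a`, `model-b`) and the dollar amounts are hypothetical. As a simplification, it treats a user's picker choice as a model only and ignores effort level.

```python
from dataclasses import dataclass
from typing import FrozenSet, Optional


@dataclass
class SeatTier:
    """Hypothetical model of the spend and model settings on the form."""
    five_hour_limit: float  # dollars per user per 5-hour window
    seven_day_limit: float  # dollars per user per 7-day window
    allowed_models: FrozenSet[str] = frozenset()
    default_model: Optional[str] = None
    always_start_with_default: bool = False

    def __post_init__(self) -> None:
        # The default model is chosen from the allowed models.
        if self.default_model is not None and self.default_model not in self.allowed_models:
            raise ValueError("default model must be an allowed model")
        # "Always start with the default model" requires a default model.
        if self.always_start_with_default and self.default_model is None:
            raise ValueError("a default model is required")


def request_allowed(tier: SeatTier, model: str, spent_5h: float, spent_7d: float) -> bool:
    """Hypothetical check of one request against the tier's settings."""
    if model not in tier.allowed_models:  # an empty set refuses every model
        return False
    # Both limits apply at once; reaching either one stops the user.
    return spent_5h < tier.five_hour_limit and spent_7d < tier.seven_day_limit


def starting_model(tier: SeatTier, user_pick: Optional[str]) -> Optional[str]:
    """Hypothetical choice of model for a new session (ignores effort level)."""
    if tier.always_start_with_default or user_pick is None:
        return tier.default_model  # None if the tier sets no default
    return user_pick


# Illustrative values only.
tier = SeatTier(10.0, 50.0, frozenset({"model-a", "model-b"}), default_model="model-a")
print(request_allowed(tier, "model-a", spent_5h=2.0, spent_7d=20.0))  # True
print(request_allowed(tier, "model-a", spent_5h=2.0, spent_7d=50.0))  # False
print(starting_model(tier, user_pick="model-b"))                      # model-b
```

In the second call the user is well under the 5-hour limit but has reached the 7-day limit, so the request is still refused.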

## Viewing and editing a tier

Go to **People > Tiers**, open a self-managed tier, and use its **Edit** form.

* Changes to spend limits and allowed models take effect immediately for every user on the tier. For example, if you lower a spend limit, a user who is already over the new limit is blocked from their next request onward until the limit resets.
* Changes to **Default model** and **Always start with the default model** reach users when Claude Desktop next [refreshes its configuration](/docs/government/config/overview#when-changes-take-effect), and a new default appears the next time they start Claude Desktop. When you set or change a tier's **Default model**, Claude Desktop prompts users on that tier who have the app open [to restart](/docs/government/config/settings#restart-deadline-for-configuration-changes). To avoid the prompt, set a tier's **Default model** before its users first open Claude Desktop.
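
The two timings above can be sketched as a toy simulation. `Tier`, `DesktopClient`, the model names, and the amounts are hypothetical and don't reflect how Claude Desktop is built. In the sketch, a lowered limit blocks the next request, and a new default arrives with the next configuration refresh and appears at the next start.

```python
from dataclasses import dataclass


@dataclass
class Tier:
    """Hypothetical tier settings as an owner edits them."""
    five_hour_limit: float
    default_model: str


def request_allowed(tier: Tier, spent_5h: float) -> bool:
    # Changes to spend limits take effect immediately.
    return spent_5h < tier.five_hour_limit


class DesktopClient:
    """Hypothetical client that holds its own copy of the default model."""

    def __init__(self, tier: Tier) -> None:
        self.tier = tier
        self.fetched_default = tier.default_model  # last value fetched
        self.active_default = tier.default_model   # value new sessions use

    def refresh_config(self) -> None:
        # Picks up the edited value without applying it yet.
        self.fetched_default = self.tier.default_model

    def restart(self) -> None:
        # A new default appears the next time the app starts.
        self.active_default = self.fetched_default


tier = Tier(five_hour_limit=20.0, default_model="model-a")
client = DesktopClient(tier)
print(request_allowed(tier, spent_5h=12.0))  # True

# The owner lowers the limit and changes the default model.
tier.five_hour_limit = 10.0
tier.default_model = "model-b"
print(request_allowed(tier, spent_5h=12.0))  # False

client.refresh_config()
print(client.active_default)  # model-a
client.restart()
print(client.active_default)  # model-b
```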

If a banner that begins **Anthropic has provided default seat tiers** appears in the organization admin portal, Anthropic has set up a self-managed seat tier for your organization to review. Click **Review seat tiers**, then adjust the tier in the **Edit** form and click **Save**, or click **Keep these values**.

## Deleting a tier

Go to **People > Tiers**, open a self-managed tier, and click **Delete** to remove it entirely. Deletion is permanent.

The deletion is refused if any users are still assigned to the tier or if any mapping on the [Group mappings](/docs/government/org-admin/provisioning) page points to it. Reassign those users and change or remove those mappings first, then delete the tier.
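
As a rough sketch of that rule, deletion amounts to a reference check followed by removal. `delete_tier`, `TierInUseError`, and the tier, user, and group names are hypothetical, and plain dictionaries stand in for assignments and group mappings.

```python
from typing import Dict, Set


class TierInUseError(Exception):
    """Hypothetical error raised when a tier is still referenced."""


def delete_tier(
    tier: str,
    tiers: Set[str],
    user_tiers: Dict[str, str],      # user -> tier
    group_mappings: Dict[str, str],  # group -> tier
) -> None:
    """Hypothetical delete that refuses while any reference remains."""
    users = sorted(u for u, t in user_tiers.items() if t == tier)
    groups = sorted(g for g, t in group_mappings.items() if t == tier)
    if users or groups:
        raise TierInUseError(f"still referenced by users={users} groups={groups}")
    tiers.remove(tier)


# Illustrative data only.
tiers = {"pilot", "standard"}
user_tiers = {"user-1": "pilot"}
group_mappings = {"analysts": "pilot"}

try:
    delete_tier("pilot", tiers, user_tiers, group_mappings)
except TierInUseError as err:
    print(err)

# Reassign the user and remove the mapping, then delete again.
user_tiers["user-1"] = "standard"
del group_mappings["analysts"]
delete_tier("pilot", tiers, user_tiers, group_mappings)
print(tiers)  # {'standard'}
```

Either kind of reference is enough to block the deletion, so clearing only the users or only the mappings isn't sufficient.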