# Seats
Source: https://claude.com/docs/government/org-admin/seats

See how many seats of each tier your organization holds, how many are assigned, and how new and unassigned users get a seat tier.

> **Who this is for:** Organization owners who need to see how many seats of each tier are available and how many are in use.

The **Seats** page shows how many seats your organization has for each [seat tier](/docs/government/org-admin/seat-tiers#the-tier-list) and how many of them are currently assigned to users. For each tier, **Assigned** is how many of your users are on that tier, and **Limit** is the number of seats your organization has been allocated. You cannot assign more users to a tier than its limit allows, and a self-managed tier [may have no limit](/docs/government/org-admin/seat-tiers#anthropic-managed-versus-self-managed-tiers). The **Assigned** count includes only [active users](/docs/government/org-admin/users#deactivated-users).
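
The relationship between **Assigned** and **Limit** can be sketched in Python. This is a minimal illustration, not a product API: the `User` type, the function names, and the tier name are hypothetical. It also assumes the limit is checked against the **Assigned** count and that `None` stands for a tier with no limit.

```python
from dataclasses import dataclass
from typing import Optional


@dataclass
class User:  # Hypothetical type, for illustration only.
    tier: Optional[str]  # None means the user holds no seat.
    active: bool


def assigned(users: list[User], tier: str) -> int:
    """Count the active users on the given tier."""
    return sum(1 for u in users if u.active and u.tier == tier)


def can_assign(users: list[User], tier: str, limit: Optional[int]) -> bool:
    """Return True if one more user fits on the tier."""
    # Assumption: None models a self-managed tier with no limit,
    # and the limit is compared against the Assigned count.
    return limit is None or assigned(users, tier) < limit


users = [
    User("Tier A", active=True),
    User("Tier A", active=True),
    User("Tier A", active=False),  # Deactivated, so not counted.
    User(None, active=True),       # No seat, so not counted.
]

print(assigned(users, "Tier A"))             # 2
print(can_assign(users, "Tier A", limit=2))  # False
print(can_assign(users, "Tier A", limit=3))  # True
```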

> [!NOTE]
>
> The **Seats** page is read-only. These tasks are covered on other pages:
>
> * **Move a user onto a different tier**: use the [Users](/docs/government/org-admin/users#assigning-a-seat-tier) page.
> * **Create or edit self-managed tiers**: use the [Tiers](/docs/government/org-admin/seat-tiers) page.
> * **Change how many seats your organization holds**: ask a [tenant administrator](/docs/government/tenant-admin/seats#change-seat-allocations). If your organization manages its own billing account, a [Primary Owner](/docs/government/org-admin/users#understanding-roles) instead uses [Seats](/docs/government/org-admin/billing#seats) on the Billing page.

## How seats are assigned automatically

Someone who joins your organization gets the first of these that applies:

1. The tier one of their directory groups is [mapped to](/docs/government/org-admin/provisioning#group-to-seat-tier).
2. The tier marked **New members start here** on the [Tiers](/docs/government/org-admin/seat-tiers) page.
3. Among tiers that have both a **Limit** and a free seat, the one with the lowest **Sort order**.

If their mapped or marked tier is full, they get no seat, even if another tier has one free. When a full tier is what keeps someone new from your directory from getting a seat, that person [isn't added yet](/docs/government/org-admin/provisioning#how-mappings-are-applied).
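
The assignment order and the full-tier rule can be sketched as a single function. This is a minimal sketch, not the actual implementation: the `Tier` type, `pick_tier`, and the tier and group names are hypothetical. When several of a person's groups are mapped, the one highest in your tenant's group priority decides, so `groups` is passed in that order, highest first.

```python
from dataclasses import dataclass
from typing import Optional


@dataclass
class Tier:  # Hypothetical type, for illustration only.
    name: str
    limit: Optional[int]  # None models a tier with no Limit.
    assigned: int
    sort_order: int
    new_members_start_here: bool = False

    def has_free_seat(self) -> bool:
        return self.limit is None or self.assigned < self.limit


def pick_tier(
    groups: list[str], group_to_tier: dict[str, str], tiers: list[Tier]
) -> Optional[str]:
    """Return the tier name for a new member, or None for no seat."""
    by_name = {t.name: t for t in tiers}

    # 1. A tier that one of the member's groups is mapped to.
    #    groups is in group priority order, so the highest mapped group decides.
    target = next(
        (by_name[group_to_tier[g]] for g in groups if g in group_to_tier), None
    )

    # 2. The tier marked "New members start here".
    if target is None:
        target = next((t for t in tiers if t.new_members_start_here), None)

    # A full mapped or marked tier means no seat; other tiers are not tried.
    if target is not None:
        return target.name if target.has_free_seat() else None

    # 3. Lowest Sort order among tiers with a Limit and a free seat.
    candidates = [t for t in tiers if t.limit is not None and t.has_free_seat()]
    if not candidates:
        return None
    return min(candidates, key=lambda t: t.sort_order).name


tiers = [
    Tier("Tier A", limit=5, assigned=5, sort_order=1),     # Full.
    Tier("Tier B", limit=5, assigned=2, sort_order=2),     # Has free seats.
    Tier("Tier C", limit=None, assigned=9, sort_order=0),  # No Limit.
]
mapping = {"engineering": "Tier A"}

print(pick_tier(["engineering"], mapping, tiers))  # None
print(pick_tier(["finance"], mapping, tiers))      # Tier B
```

In the first call, the mapped tier is full, so the member gets no seat even though Tier B has room. In the second call, no mapping or marked tier applies, and Tier C is skipped despite its lower **Sort order** because it has no **Limit**.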

Anyone else with no seat is **Unassigned** and has no model access. If you add more seats later, only unassigned users in a mapped group get one automatically. For everyone else, an owner can [choose a tier](/docs/government/org-admin/users#assigning-a-seat-tier), as can a tenant administrator from your organization's admin view.
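
The effect of adding seats on **Unassigned** users can be sketched as follows. The function, user names, group names, and tier names are hypothetical, and each user's groups are listed in your tenant's group priority order, highest first.

```python
def seat_after_increase(
    unassigned: dict[str, list[str]],  # User name -> directory groups, highest priority first.
    group_to_tier: dict[str, str],     # Directory group -> tier name.
    free_seats: dict[str, int],        # Tier name -> free seats after the increase.
) -> dict[str, str]:
    """Hypothetical helper: return the users who get a seat automatically."""
    remaining = dict(free_seats)  # Copy so the caller's counts are unchanged.
    seated = {}
    # The mapped group highest in group priority decides the tier.
    for user, groups in unassigned.items():
        tier = next((group_to_tier[g] for g in groups if g in group_to_tier), None)
        # Users with no mapped group are skipped and stay Unassigned.
        if tier is not None and remaining.get(tier, 0) > 0:
            remaining[tier] -= 1
            seated[user] = tier
    return seated


waiting = {"user-1": ["engineering"], "user-2": []}
print(seat_after_increase(waiting, {"engineering": "Tier A"}, {"Tier A": 2}))
# {'user-1': 'Tier A'}
```

One seat in Tier A is still free, but `user-2` is in no mapped group and stays **Unassigned** until someone chooses a tier for them.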

> [!NOTE]
>
> **Tiers with a seat limit.** A self-managed tier has no **Limit** unless one is set for it. People who already hold a seat keep their tier when a **Limit** or **Sort order** changes, though [mapping groups to tiers](/docs/government/org-admin/provisioning#group-to-seat-tier) can move some of them.