# Setup wizard
Source: https://claude.com/docs/government/org-admin/setup-wizard

Setup wizard for a new organization: how to open it, and what the seat tiers, seats and credits, products, and finish steps cover.

> **Who this is for:** Organization owners setting up a newly created organization, or returning to finish setup later.

When a tenant administrator creates your organization and names you as its primary owner, a few things still need to be in place before your team can use Claude. The setup wizard walks you through those items in order, shows you which ones are already done, and tells you when something is waiting on someone else.

Until setup is complete, a banner reading **A few steps remain before your team can use Claude** appears in the organization admin portal. Click **Resume setup** in that banner to open the wizard. The banner goes away once every required item is complete, and it reappears on its own if a required item later becomes incomplete, for example if a spend cap is set too low.
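
The banner rule can be modeled as a check over the current state of each setup item. The following is a minimal sketch, not the portal's actual code: `SetupItem`, `show_setup_banner`, and the sample item names are hypothetical, and it assumes the banner depends only on whether each required item is complete right now.

```python
from dataclasses import dataclass, replace


@dataclass(frozen=True)
class SetupItem:
    """Hypothetical model of one setup item (illustration only)."""
    name: str
    required: bool
    complete: bool


def show_setup_banner(items: list[SetupItem]) -> bool:
    """Return True while at least one required item is incomplete."""
    # Assumption: only the current state matters, so nothing records
    # that the banner was hidden earlier.
    return any(item.required and not item.complete for item in items)


# Hypothetical sample items.
spend_cap = SetupItem("spend cap", required=True, complete=True)
optional_item = SetupItem("optional item", required=False, complete=False)

# Every required item is complete, so the banner is hidden.
print(show_setup_banner([spend_cap, optional_item]))  # False

# The spend cap is later set too low, so the banner comes back.
cap_too_low = replace(spend_cap, complete=False)
print(show_setup_banner([cap_too_low, optional_item]))  # True
```

In this model an incomplete optional item never triggers the banner, and a required item that becomes incomplete brings it back with no extra step.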

Use **Continue later** on any step to leave the wizard, and come back through the banner whenever you are ready. The wizard makes the same changes as the matching pages in the admin portal.

## Wizard steps

* **Welcome.** Your tenant administrator configures single sign-on and provisioning, so you do not set them up in this wizard. Your members appear in this organization once they sign in through the tenant's identity provider, provided your tenant administrator's routing rules send them here.
* **Seat tiers.** This step lists every tier available to your organization. See [Seat tiers](/docs/government/org-admin/seat-tiers#creating-a-self-managed-tier) for more on creating and editing tiers.
* **Seats & credits.** This step is a status display rather than a form, because [seats](/docs/government/org-admin/seats) are allocated outside the wizard and Anthropic adds credits to the [billing account](/docs/government/org-admin/billing) your organization draws from. Each line is a check from the [Readiness](/docs/government/org-admin/readiness#what-the-checks-mean) page and names who that check is waiting on.
* **Products.** This step lists the Claude products your members sign in to, such as Claude Desktop, Claude Code, and Claude for Microsoft 365, each with a switch. Turning a product on allows your members to sign in to that application, unless your tenant administrator has turned it off for the whole tenant. A product that is not available appears with its switch disabled and a note to contact Anthropic. This step is marked **Optional** in the step list, and you can change these switches later from the [Config](/docs/government/org-admin/configuration) page.
* **Finish.** The final step shows the full readiness checklist for your organization. For what the checks mean, see [Readiness](/docs/government/org-admin/readiness#what-the-checks-mean).
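
The **Products** step combines three conditions: whether the product is available, whether the tenant administrator has turned it off, and whether your organization's switch is on. The following is a minimal sketch of how they might combine, not the portal's actual code: `ProductState`, its fields, and both functions are hypothetical. It covers only the product switch, not single sign-on or routing.

```python
from dataclasses import dataclass


@dataclass(frozen=True)
class ProductState:
    """Hypothetical settings for one product (illustration only)."""
    available: bool          # False means the switch is shown disabled
    tenant_turned_off: bool  # set by the tenant administrator
    org_switch_on: bool      # set in the wizard or on the Config page


def switch_is_disabled(product: ProductState) -> bool:
    """An unavailable product appears with its switch disabled."""
    return not product.available


def members_can_sign_in(product: ProductState) -> bool:
    """The tenant-wide off setting overrides the organization's switch."""
    return product.org_switch_on and not product.tenant_turned_off


# On for the organization and not turned off for the tenant.
print(members_can_sign_in(ProductState(True, False, True)))  # True

# On for the organization but turned off for the whole tenant.
print(members_can_sign_in(ProductState(True, True, True)))  # False
```

In this model your organization's switch can allow a product only when the tenant administrator has not turned it off.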