# Users
Source: https://claude.com/docs/government/org-admin/users

Find a user, change their role or seat tier, sign them out everywhere, deactivate or reactivate them, reset their usage limits, and see what each role can do.

> **Who this is for:** Organization owners who need to manage individual users' roles, seat tiers, and usage limits.

The **Users** page lists everyone in your organization and lets you manage their access. Use **Filters** to narrow the list by role or seat tier, or to include deactivated accounts.

> [!NOTE]
>
> These cases are covered on other pages:
>
> * **Adding people to your organization**: see [How people get access](/docs/government/overview#how-people-get-access)
> * **Users your directory provisions**: provisioning can overwrite a role or seat tier you set here, including **Unassigned**; see [What your directory controls](/docs/government/org-admin/provisioning#what-your-directory-controls)

## Understanding roles

A **role** controls what a person can do in the admin portal. It has no effect on which Claude models they can use or how much they can use them; their [seat tier](/docs/government/org-admin/seat-tiers) controls both.

* A **User** can use the Claude products but has no admin access.
* An **Owner** can access this organization admin portal and manage its users, seats, and settings.
* A **Primary Owner** can do everything an Owner can, and can also grant or remove the Primary Owner role and change a Primary Owner's seat tier.

There are no additional roles such as Billing or Developer. Tenant administrator access is a separate tenant-level membership managed on the [Admins](/docs/government/tenant-admin/admins) page, not an organization role. A tenant administrator can grant or remove the Primary Owner role and change a Primary Owner's seat tier, unless your organization [manages its own billing account](/docs/government/org-admin/billing#seats).

An organization can have up to three active Primary Owners. If your organization no longer has a Primary Owner who can sign in, ask a tenant administrator to promote a replacement. If your organization [manages its own billing account](/docs/government/org-admin/billing#seats), contact Anthropic instead to have a new Primary Owner appointed. Until then, your Owners and tenant administrators can keep managing users and settings.
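
The rules for who can manage Primary Owners depend on role, tenant administrator access, and billing setup, so a minimal sketch may help show how they combine. All names here (`Role`, `can_manage_primary_owners`, `replacement_contact`, and their parameters) are hypothetical and are not part of any Claude API.

```python
from enum import Enum


class Role(Enum):
    """Hypothetical model of the three organization roles."""
    USER = "User"
    OWNER = "Owner"
    PRIMARY_OWNER = "Primary Owner"


def can_manage_primary_owners(role: Role, is_tenant_admin: bool, self_billed: bool) -> bool:
    """Hypothetical check: can this person grant or remove the Primary Owner
    role, or change a Primary Owner's seat tier?"""
    if role is Role.PRIMARY_OWNER:
        return True
    # Tenant admin access is separate from the role and does not grant this
    # ability when the organization manages its own billing account.
    return is_tenant_admin and not self_billed


def replacement_contact(self_billed: bool) -> str:
    """Hypothetical helper: who to ask when no Primary Owner can sign in."""
    return "Anthropic" if self_billed else "tenant administrator"
```

Tenant administrator access is a separate flag rather than a fourth `Role` value because it is a tenant-level membership, not an organization role.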

## Change a role

Use the **Role** dropdown on a user's card to change their role. The change applies immediately, and a user who is promoted to Owner can open the admin portal as soon as they refresh.

The dropdown refuses any change that would violate one of the following safeguards:

* You cannot change your own role.
* An Owner can freely move people between User and Owner, but can't grant or remove the [Primary Owner](#understanding-roles) role.
* You cannot demote the organization's only active Primary Owner. Promote a second person to Primary Owner first, then demote the original.
* You cannot promote a deactivated user to Primary Owner. Reactivate them first.
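
The four safeguards above can be sketched as a single check. This is a minimal illustration that assumes the person making the change already has admin access; `Member`, `role_change_error`, the messages, and the order of the checks are hypothetical.

```python
from dataclasses import dataclass
from typing import List, Optional

PRIMARY_OWNER = "Primary Owner"


@dataclass(frozen=True)
class Member:
    """Hypothetical user record."""
    email: str
    role: str
    active: bool = True


def role_change_error(
    actor_email: str,
    actor_manages_primary_owners: bool,
    target: Member,
    new_role: str,
    members: List[Member],
) -> Optional[str]:
    """Return why the change is refused, or None if it is allowed.
    The check order and messages are assumptions."""
    if actor_email == target.email:
        return "cannot change your own role"

    # Granting or removing Primary Owner needs more than the Owner role.
    if PRIMARY_OWNER in (target.role, new_role) and not actor_manages_primary_owners:
        return "cannot grant or remove Primary Owner"

    # Refuse a demotion that would leave no active Primary Owner.
    active_primaries = sum(1 for m in members if m.role == PRIMARY_OWNER and m.active)
    demoting = target.role == PRIMARY_OWNER and new_role != PRIMARY_OWNER
    if demoting and target.active and active_primaries == 1:
        return "promote a second Primary Owner first"

    if new_role == PRIMARY_OWNER and not target.active:
        return "reactivate the user first"

    return None
```

In this sketch, handing over the role takes two changes: promote the new Primary Owner, then have someone else demote the original, since nobody can change their own role.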

## Assigning a seat tier

Use the **Seat tier** dropdown to move a user onto a different tier or back to **Unassigned**. An unassigned user has no model access, but keeps their account and any admin access.

* A tier marked **(at capacity)** has no seats remaining and can't be selected.
* A tier listed under **No seats in this organization** can't be selected until your organization is [given seats on it](/docs/government/tenant-admin/seats#change-seat-allocations).
* An Owner can't change a [Primary Owner's](#understanding-roles) seat tier.
* If one of the user's directory groups is mapped to a different seat tier, the mapping moves the user back to that tier. Change the [mapping](/docs/government/org-admin/provisioning#group-to-seat-tier) or the user's groups first.
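
The first three rules above decide whether a tier can be selected, and the last decides whether the selection sticks. A minimal sketch of that split follows; `Tier`, `selection_error`, and `effective_tier` are hypothetical names.

```python
from dataclasses import dataclass
from typing import Optional


@dataclass(frozen=True)
class Tier:
    """Hypothetical seat tier with its seat counts."""
    name: str
    seats_allocated: int
    seats_used: int


def selection_error(
    tier: Optional[Tier],
    target_is_primary_owner: bool,
    actor_manages_primary_owners: bool,
) -> Optional[str]:
    """Return why the tier can't be selected, or None. A tier of None means Unassigned."""
    if target_is_primary_owner and not actor_manages_primary_owners:
        return "cannot change a Primary Owner's seat tier"
    if tier is None:
        return None
    if tier.seats_allocated == 0:
        return "no seats in this organization"
    if tier.seats_used >= tier.seats_allocated:
        return "at capacity"
    return None


def effective_tier(chosen: Optional[Tier], mapped: Optional[Tier]) -> Optional[Tier]:
    """A directory group mapping overrides the manual choice, unless the mapped tier is full."""
    if mapped is None or mapped.seats_used >= mapped.seats_allocated:
        return chosen
    return mapped
```

A selection can pass `selection_error` and still be undone by `effective_tier`, which is why the mapping or the user's groups should change first.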

A tier change takes effect on the user's next request. Any model that the new tier does not allow becomes unavailable to them immediately. Moving a user between tiers does not reset their usage counters; their existing usage is measured against the new tier's limits on their next request.
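
Because usage carries over, a move to a smaller tier can block a user right away. The sketch below illustrates this; the class and function names, model names, and spend amounts are all hypothetical.

```python
from dataclasses import dataclass
from typing import FrozenSet


@dataclass(frozen=True)
class SeatTier:
    """Hypothetical tier; limits are in arbitrary spend units."""
    allowed_models: FrozenSet[str]
    limit_5h: int
    limit_7d: int


@dataclass
class SeatedUser:
    """Usage counters belong to the user, so they survive a tier change."""
    tier: SeatTier
    used_5h: int = 0
    used_7d: int = 0


def request_allowed(user: SeatedUser, model: str) -> bool:
    """Check the model and both limits against the user's current tier."""
    return (
        model in user.tier.allowed_models
        and user.used_5h < user.tier.limit_5h
        and user.used_7d < user.tier.limit_7d
    )


# Hypothetical tiers and usage.
large = SeatTier(frozenset({"model-a", "model-b"}), limit_5h=20, limit_7d=100)
small = SeatTier(frozenset({"model-a"}), limit_5h=5, limit_7d=50)
user = SeatedUser(tier=large, used_5h=8, used_7d=30)

before = request_allowed(user, "model-a")  # True: 8 is under 20, 30 is under 100
user.tier = small                          # counters are left unchanged
after = request_allowed(user, "model-a")   # False: 8 is over the new limit of 5
```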

## Reset usage limits

Every [seat tier](/docs/government/org-admin/seat-tiers) sets a **5-hour** and a **7-day** spend limit for each user. When a user reaches either limit, further requests are refused until that limit resets. The **Usage** bars on a user's card show how much of each limit the user has used. Hover over the bars to see when each limit resets.

To let a user who has hit a limit continue working immediately, select **Reset usage limits** in the **…** menu on their card. The action appears only while the [**Let organizations manage their own seat tiers**](/docs/government/config/settings#let-organizations-manage-their-own-seat-tiers) setting is on, which a tenant administrator can change. You cannot reset limits for users on [Anthropic-managed tiers](/docs/government/org-admin/seat-tiers#anthropic-managed-versus-self-managed-tiers). A reset clears the user's usage against both limits, but that usage still shows on the [Analytics](/docs/government/org-admin/analytics) page.
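
One way to picture a reset is two limit counters kept apart from a usage history. This minimal sketch assumes that split and leaves out the timed resets; `Usage`, `reset_usage_limits`, and the amounts are hypothetical.

```python
from dataclasses import dataclass, field
from typing import List


@dataclass
class Usage:
    """Hypothetical per-user usage, in arbitrary spend units."""
    used_5h: int = 0
    used_7d: int = 0
    history: List[int] = field(default_factory=list)  # stands in for Analytics data

    def record(self, amount: int) -> None:
        """Count spend against both limits and keep it in the history."""
        self.used_5h += amount
        self.used_7d += amount
        self.history.append(amount)

    def blocked(self, limit_5h: int, limit_7d: int) -> bool:
        """Reaching either limit blocks further requests."""
        return self.used_5h >= limit_5h or self.used_7d >= limit_7d


def reset_usage_limits(usage: Usage, setting_on: bool, anthropic_managed: bool) -> bool:
    """Clear both counters if a reset is permitted; return whether it happened."""
    if not setting_on or anthropic_managed:
        return False
    usage.used_5h = 0
    usage.used_7d = 0
    return True  # history is left intact


usage = Usage()
usage.record(10)
was_blocked = usage.blocked(limit_5h=10, limit_7d=70)  # True
reset_usage_limits(usage, setting_on=True, anthropic_managed=False)
is_blocked = usage.blocked(limit_5h=10, limit_7d=70)   # False
```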

## Sign out everywhere

The **…** menu on each card has **Sign out everywhere**, which ends every session the user has open, in the browser and in Claude apps on all their devices. They can sign in again unless their account is deactivated.

## Deactivated users

To end a user's access, first end their sign-in at your identity provider. Then select **Deactivate** in the **…** menu on their card. This signs the account out everywhere, blocks further sign-in, and releases its [seat](/docs/government/org-admin/seats). Any [admin API key](/docs/government/org-admin/admin-api-keys#rotate-or-revoke-a-key) they could have seen keeps working until you revoke it. If your directory lists the person, deactivate or remove them there too, because an active entry with the same email address can give them access again.

**Deactivate** is unavailable for a Primary Owner until their [role is changed](#change-a-role), and for a tenant administrator until their [admin access is removed](/docs/government/tenant-admin/admins#removing-a-tenant-administrator).

To reactivate an account, turn on **Show deactivated** under **Filters** and select **Reactivate** in the **…** menu on the user's card. The account keeps its role but not its [seat tier](#assigning-a-seat-tier).

If the menu says **Managed by your identity provider**, deactivate or reactivate the user [in the directory](/docs/government/org-admin/provisioning#what-your-directory-controls) instead.
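
The deactivation and reactivation behavior above can be sketched as state changes on an account. `Account`, its fields, and both functions are hypothetical, and modeling the released seat as a tier of `None` is an assumption. The sketch covers only this page, not the steps in your identity provider, directory, or API keys.

```python
from dataclasses import dataclass, field
from typing import Optional, Set


@dataclass
class Account:
    """Hypothetical account state."""
    role: str
    seat_tier: Optional[str]
    active: bool = True
    is_tenant_admin: bool = False
    directory_managed: bool = False
    sessions: Set[str] = field(default_factory=set)


def deactivate(account: Account) -> None:
    """Sign out everywhere, block sign-in, and release the seat."""
    if account.directory_managed:
        raise PermissionError("deactivate the user in the directory")
    if account.role == "Primary Owner":
        raise PermissionError("change the role first")
    if account.is_tenant_admin:
        raise PermissionError("remove tenant admin access first")
    account.sessions.clear()
    account.active = False
    account.seat_tier = None  # assumption: a released seat leaves no tier


def reactivate(account: Account) -> None:
    """Allow sign-in again; the role is kept and the seat tier is not restored."""
    if account.directory_managed:
        raise PermissionError("reactivate the user in the directory")
    account.active = True


account = Account(role="Owner", seat_tier="standard", sessions={"browser", "desktop"})
deactivate(account)
reactivate(account)  # role is still "Owner"; seat_tier is None
```

In this sketch a reactivated Owner regains admin access but needs a seat tier again before using models.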

Deactivating a user leaves their Claude Desktop conversations and projects on the devices they used. To remove them, see [Removing data](/docs/third-party/claude-desktop/data-storage#removing-data) in the Claude Desktop documentation.

## Copy user email addresses

To email everyone in your organization, select the **Copy user email addresses** button at the top of the **Users** page. The page that opens lists the email address of every user who is not deactivated.